---
name: amendment-history
description: >
  Trace how a contract has changed across its base agreement and all amendments —
  either a summary of all changes over time, or a provision trace for a specific
  clause. Use when the user says "what changed in this contract over time", "show
  me the amendment history", "where's the latest [clause]", "how has [provision]
  evolved", or uploads multiple versions of an agreement.
argument-hint: "[file(s) | [CLM ID (coming soon)] | [repository link (coming soon)]] [--provision <clause name>]"
---

# /amendment-history

Loads a base agreement and all amendments, then either summarizes what
changed over time or traces a specific provision to its current
controlling language.

## Instructions

1. **Get the documents:** From file upload, [CLM ID (coming soon)], or
   [repository link (coming soon)]. Accept multiple files in one invocation.
   If none are provided, ask for them.

2. **Detect the mode** by parsing the request per the mode detection rules
   below. If a provision is clearly named (in the request or via
   `--provision`), go straight to Mode 2. If no provision is mentioned, run
   Mode 1. Ask only if the request is genuinely ambiguous.

3. **Run the workflow below.** Follow it fully.

4. **Offer follow-ups after output:**
   - "Want me to trace another provision?"
   - "Want a full playbook review of the current agreement as amended?"
     (routes to vendor-agreement-review)
   - "Want a stakeholder summary of the key changes?"
     (routes to stakeholder-summary)

## Examples

```
/commercial-legal:amendment-history acme-msa.pdf amendment-1.pdf amendment-2.pdf
```

```
/commercial-legal:amendment-history --provision indemnity
```

```
/commercial-legal:amendment-history
[paste agreement and amendment text]
```

---

## Matter context

Check `## Matter workspaces` in the practice-level CLAUDE.md. If `Enabled` is `✗` (the default for in-house users), skip the rest of this paragraph: skills use practice-level context and the matter machinery stays invisible. If it is enabled and there is no active matter, ask: "Which matter is this for? Run `/commercial-legal:matter-workspace switch <slug>` or say `practice-level`." Load the active matter's `matter.md` for matter-specific context and overrides. Write outputs to the matter folder at `~/.claude/plugins/config/claude-for-legal/commercial-legal/matters/<matter-slug>/`. Never read another matter's files unless `Cross-matter context` is `on`.
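
The branching above is easier to check as code. This is a minimal sketch, assuming the `Enabled` and `Cross-matter context` settings have already been read into booleans. The function names and the action labels (`"practice-level"`, `"ask"`, `"matter"`) are hypothetical; only the folder path comes from this section.

```python
from pathlib import Path
from typing import Optional

# Path from this section; call .expanduser() before any file I/O.
MATTERS_ROOT = Path("~/.claude/plugins/config/claude-for-legal/commercial-legal/matters")


def resolve_context(enabled: bool, active_slug: Optional[str]) -> tuple[str, Optional[Path]]:
    """Hypothetical helper: return (action label, output folder)."""
    if not enabled:
        return "practice-level", None  # matter machinery stays invisible
    if not active_slug:
        return "ask", None  # prompt the user to pick a matter
    return "matter", MATTERS_ROOT / active_slug


def may_read(slug: str, active_slug: str, cross_matter_on: bool) -> bool:
    """Hypothetical helper: other matters are readable only with cross-matter context on."""
    return slug == active_slug or cross_matter_on
```

Checking `enabled` first means in-house users with workspaces off are never asked about a matter.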

---

## Purpose

Contracts accumulate amendments. By the third amendment, nobody remembers
what the original said or which version of a clause controls. This skill
reads the base agreement and all amendments in chronological order and
either summarizes what changed across the whole contract or traces a
specific provision through every version to find the current controlling
language.

## Mode detection

Parse the user's request to determine which mode to run. Do not ask
which mode unless the request is genuinely ambiguous.

**Mode 1: Summary** (no specific provision mentioned)

Trigger phrases: "what changed", "amendment history", "show me changes
over time", "summarize amendments", "what does this contract look like now"

**Mode 2: Provision trace** (specific clause or topic named)

Trigger phrases: "where's the [clause]", "latest [provision]", "how did
[term] change", "find the indemnity", "what does it say now about [topic]"

Common provision mappings:
- "indemnity" / "indemnification" → indemnification section
- "liability" / "liability cap" → limitation of liability
- "termination" → term and termination
- "data" / "privacy" / "DPA" → data protection provisions
- "IP" / "intellectual property" → IP ownership and licenses
- "price" / "fees" / "payment" → payment terms
- "auto-renewal" / "renewal" → renewal mechanics
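
The mappings above amount to an alias lookup. A minimal sketch, assuming case-insensitive whole-word matching is enough for a first pass; the aliases and targets come from the list, while `PROVISION_ALIASES` and `match_provisions` are hypothetical names.

```python
import re

# Aliases copied from the mapping list; the dict name is hypothetical.
PROVISION_ALIASES = {
    "indemnification section": ["indemnity", "indemnification"],
    "limitation of liability": ["liability", "liability cap"],
    "term and termination": ["termination"],
    "data protection provisions": ["data", "privacy", "DPA"],
    "IP ownership and licenses": ["IP", "intellectual property"],
    "payment terms": ["price", "fees", "payment"],
    "renewal mechanics": ["auto-renewal", "renewal"],
}


def match_provisions(request: str) -> list[str]:
    """Hypothetical helper: return every provision whose alias appears as a whole word."""
    matches = []
    for provision, aliases in PROVISION_ALIASES.items():
        # \b keeps short aliases such as "IP" from matching inside longer words.
        if any(re.search(rf"\b{re.escape(alias)}\b", request, re.IGNORECASE)
               for alias in aliases):
            matches.append(provision)
    return matches
```

Word boundaries matter here: a plain substring test would find "IP" inside "relationship". Returning a list rather than the first hit preserves cases where a request touches more than one provision.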

If the term is ambiguous and maps to more than one provision, list the
candidates and ask which one:
> "I found [N] provisions related to [term] — [list them]. Which one?"

If the overall request is ambiguous between modes, ask one question:
> "Summary of all changes across the contract, or trace a specific
> provision — like indemnity, liability, or termination?"
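
Taken together, the mode rules reduce to a short decision. A minimal sketch, assuming the candidate provisions have already been identified and that "ambiguous between modes" arrives as a judgment call in a boolean. `next_step`, `mode_unclear`, and the returned labels are hypothetical.

```python
from typing import Optional


def next_step(term: str, candidates: list[str],
              mode_unclear: bool = False) -> tuple[str, Optional[str]]:
    """Hypothetical helper: return (action label, provision or question)."""
    if len(candidates) == 1:
        return "mode-2", candidates[0]  # one clear provision: trace it
    if len(candidates) > 1:
        listed = ", ".join(candidates)
        return "ask", (f"I found {len(candidates)} provisions related to "
                       f"{term}: {listed}. Which one?")
    if mode_unclear:  # assumption: set by judgment, not by keyword
        return "ask", ("Summary of all changes across the contract, "
                       "or trace a specific provision?")
    return "mode-1", None  # no provision mentioned: summarize
```

A single named provision is checked first, so a request such as "what changed in the indemnity" goes to Mode 2 even though it contains a Mode 1 trigger phrase.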

---

## Step 1: Load and order the documents

Accept documents from any of these sources:

**[CLM integration coming soon] (if connected):**
Search by counterparty name or agreement title. Pull the base agreement
and all amendments. CLM record metadata typically includes execution
dates; use them to establish chronological order.

**[Document repository integration coming soon] (if connected):**
Search by counterparty name or filename. Look for files matching patterns
like "Amendment", "Addendum", "Amendment No. 1", "First Amendment", or
numbered suffixes. Pull all matches, sort them provisionally by file date
or filename numbering, then confirm the order with the ordering rules below.
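
Filename numbering can be read with two patterns, one for numerals and one for ordinal words. A minimal sketch, assuming English titles and ordinals up to "tenth"; `sequence_number` and both regular expressions are hypothetical, not part of any repository integration.

```python
import re
from typing import Optional

# Assumption: ordinals beyond "tenth" are rare enough to handle by hand.
ORDINALS = {word: n for n, word in enumerate(
    ["first", "second", "third", "fourth", "fifth",
     "sixth", "seventh", "eighth", "ninth", "tenth"], start=1)}

# Matches "amendment-1" or "Amendment No. 12"; (?!\d) rejects four-digit years.
NUMBERED = re.compile(
    r"(?:amendment|addendum)[\s_-]*(?:no\.?)?[\s_-]*(\d{1,3})(?!\d)", re.IGNORECASE)
# Matches "Second Amendment".
WORDED = re.compile(
    rf"({'|'.join(ORDINALS)})[\s_-]+(?:amendment|addendum)", re.IGNORECASE)


def sequence_number(filename: str) -> Optional[int]:
    """Hypothetical helper: return the amendment number, or None if not stated."""
    match = NUMBERED.search(filename)
    if match:
        return int(match.group(1))
    match = WORDED.search(filename)
    if match:
        return ORDINALS[match.group(1).lower()]
    return None
```

Lettered titles such as "Addendum A" return `None`, since neither pattern reads letters. A date directly after the word (for example `amendment 03-15-2024`) would be misread as a number, so treat the result as provisional.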

**Direct upload:**
The user provides files directly. In most cases the order is clear
from document titles (e.g., "Amendment No. 1", "Second Amendment",
"Addendum A") or from dates in the filename or document header; when
it is, proceed without asking.

Only ask the user to confirm ordering if:
- Filenames give no indication of sequence (e.g., "agreement-final.pdf",
  "agreement-v2.pdf", "agreement-markup.pdf")
- Dates are absent from both filenames and document headers
- Two documents appear to be the same amendment version
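
The confirmation test can be sketched as below. Ordering that shows in titles or dates is enough to proceed, and a repeated sequence number triggers a question. `Upload`, its fields, and `needs_confirmation` are hypothetical.

```python
from dataclasses import dataclass
from datetime import date
from typing import Optional


@dataclass
class Upload:
    """Hypothetical record for one uploaded file."""
    filename: str
    sequence: Optional[int]  # from the filename or title, None if not indicated
    dated: Optional[date]    # from the filename or document header


def needs_confirmation(uploads: list[Upload]) -> bool:
    """Hypothetical helper: True when the user should confirm the order."""
    numbers = [u.sequence for u in uploads if u.sequence is not None]
    has_duplicate = len(numbers) != len(set(numbers))  # same amendment twice
    no_sequence = not numbers
    no_dates = all(u.dated is None for u in uploads)
    return has_duplicate or (no_sequence and no_dates)
```

A mix of numbered-only and dated-only files does not ask; any uncertainty about the inferred order is noted at the top of the output instead.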

If the order was inferred rather than confirmed and any document's position
is uncertain, say so at the top of the output (otherwise add no note):
> "Order inferred from document titles — one item I was less certain
> about: [specific document]. Confirm if this affects your review."

**Ordering rules:**
- Always establish chronological order before reading the substantive
  provisions.
- If execution dates are available in metadata, use them.
- If not, look for dates in the document header or recitals
  ("This Amendment, dated as of...").
- Amendments often reference the agreement they modify ("this Amendment
  to the Master Services Agreement dated [X]") — use these references
  to confirm the chain.
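
The date fallback and the chain check can be sketched as follows. This assumes dates are written like "March 3, 2023" and that recitals use the two phrasings quoted in the rules; real documents vary more. The function names and patterns are hypothetical.

```python
import re
from datetime import date, datetime
from typing import Optional

DATE = r"([A-Z][a-z]+ \d{1,2}, \d{4})"  # assumption: "Month D, YYYY" only
OWN_DATE = re.compile(r"This Amendment, dated as of\s+" + DATE)
BASE_DATE = re.compile(r"Agreement dated\s+(?:as of\s+)?" + DATE)


def find_date(pattern: re.Pattern, text: str) -> Optional[date]:
    """Hypothetical helper: parse the first date the pattern captures."""
    match = pattern.search(text)
    if not match:
        return None
    try:
        return datetime.strptime(match.group(1), "%B %d, %Y").date()
    except ValueError:  # captured text was not a real calendar date
        return None


def execution_date(metadata_date: Optional[date], header: str) -> Optional[date]:
    """Prefer metadata; fall back to the amendment's own recital date."""
    return metadata_date or find_date(OWN_DATE, header)


def confirms_chain(header: str, base_date: date) -> bool:
    """True if the amendment cites an agreement with the base agreement's date."""
    return find_date(BASE_DATE, header) == base_date
```

Two separate patterns are used because a recital often carries both dates; taking the first date found could sort an amendment by the date of the agreement it modifies.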

---

## Privilege inheritance

This skill reads the base agreement and amendments, which are often privileged or confidential in their own right and typically used for privileged analysis. The output inherits the source's privilege and confidentiality status. Prepend the work-product header from the `## Outputs` section of `~/.claude/plugins/config/claude-for-legal/commercial-legal/CLAUDE.md` to every output below, distribute the output only within the privilege circle, and store it where privileged materials live. Strip the header before any external delivery.
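
The prepend and strip steps can be sketched as a pair. This assumes the header text has already been read from `## Outputs` and is separated from the body by one blank line; `add_header` and `strip_header` are hypothetical names.

```python
def add_header(output: str, header: str) -> str:
    """Hypothetical helper: prepend the work-product header exactly once."""
    prefix = header + "\n\n"  # assumption: one blank line after the header
    return output if output.startswith(prefix) else prefix + output


def strip_header(output: str, header: str) -> str:
    """Hypothetical helper: remove the header before external delivery."""
    prefix = header + "\n\n"
    if not output.startswith(prefix):
        # Fail loudly so an edited header is not sent out unnoticed.
        raise ValueError("expected header not found at the top of the output")
    return output[len(prefix):]
```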

## Step 2: Read and index

Read each document in chronological order. For each, extract:
- Document type (base agreement, amendment number, addendum, etc.)
- Execution date
- Parties (confirm they match across documents — flag if a new party
  was added or a party name changed)
- A list of provisions explicitly modified, added, or deleted

Build a working index before producing output. Use it internally to
drive the output — do not show it to the user.
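
One possible shape for the working index, with the party check run over consecutive documents. A minimal sketch: the fields mirror the extraction list above, but the class names, field names, and exact-string comparison of party names are assumptions.

```python
from dataclasses import dataclass, field
from datetime import date


@dataclass
class Change:
    """Hypothetical record for one provision touched by a document."""
    provision: str
    section: str
    action: str  # "modified", "added", or "deleted"


@dataclass
class IndexedDoc:
    """Hypothetical index entry for one document."""
    doc_type: str
    executed: date
    parties: set[str]
    changes: list[Change] = field(default_factory=list)


def party_flags(docs: list[IndexedDoc]) -> list[str]:
    """Flag each document whose parties differ from the previous document's."""
    ordered = sorted(docs, key=lambda d: d.executed)
    flags = []
    for prev, cur in zip(ordered, ordered[1:]):
        added = sorted(cur.parties - prev.parties)
        dropped = sorted(prev.parties - cur.parties)
        if added or dropped:
            flags.append(f"{cur.doc_type}: added {added}, dropped {dropped}")
    return flags
```

A name change shows up as one party added and one dropped in the same document; the sketch reports both and does not decide whether it is a rename or a new party.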

---

## Mode 1: Summary of all changes

### Section reference rule

Every finding must include an inline section reference so the reader
can verify it against the source document without searching:
> "Termination for convenience (§12.3): Added. Customer may terminate
> on 90 days' written notice with no fee after the initial term."

If a provision spans multiple sections or the section number changed
across amendments, cite all references:
> "Indemnification (§9.1 base; §9.1 restated in Amendment 5)"

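Both citation forms can come from one formatter. A minimal sketch, assuming each reference is a (section, source note) pair; `cite` is a hypothetical name.

```python
def cite(provision: str, refs: list[tuple[str, str]]) -> str:
    """Hypothetical helper: format a provision with its section references."""
    if not refs:
        # Every finding needs a reference, so an empty list is an error.
        raise ValueError(f"no section reference for {provision}")
    if len(refs) == 1:
        return f"{provision} (§{refs[0][0]})"  # single reference: section only
    joined = "; ".join(f"§{section} {note}" for section, note in refs)
    return f"{provision} ({joined})"
```

For example, `cite("Indemnification", [("9.1", "base"), ("9.1", "restated in Amendment 5")])` produces the multi-reference form quoted above.
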
### Output format

```markdown
# Amendment History: [Counterparty] — [Agreement type]

**Base agreement:** [date]
**Amendments:** [N] ([date of first] → [date of last])
**Last amended:** [date]

---

## What changed — chronological

### Amendment 1 — [date]
**Purpose:** [one sentence — why this amendment existed, from recitals
or clear from context. If not stated, omit rather than guess.]

**Material changes:**
- [Provision] (§[X.X]): [what it said before → what it says now,
  in plain English]
- [New provision added] (§[X.X]): [what it does]
- [Provision deleted] (§[X.X]): [what was removed and why it matters]

### Amendment 2 — [date]
[same structure]

[repeat for each amendment]

---

## Net current state

| Provision | Current position | §Ref | Last changed |
|---|---|---|---|
| [clause] | [plain English summary] | §[X.X] | Amendment N, [date] |
| [clause] | [unchanged from base] | §[X.X] | Base agreement |

---

## Watch items
[Flag anything that looks inconsistent — e.g., an amendment modifying
a provision that was already deleted, contradictory language between
amendments, a party name that changed without a formal assignment,
or a provision where the section number shifted across documents.
Include section references on every flag.]
```
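
The "Net current state" table and two of the watch items can be derived by replaying changes in chronological order. A minimal sketch, assuming each event is a (source, provision, section, action) tuple and that base-agreement provisions are recorded as `"added"`; `replay` and the event shape are hypothetical.

```python
def replay(events: list[tuple[str, str, str, str]]):
    """Hypothetical helper: return (provision -> (section, last source), watch items)."""
    state: dict[str, tuple[str, str]] = {}
    deleted: set[str] = set()
    watch: list[str] = []
    for source, provision, section, action in events:  # oldest first
        if action == "modified" and provision in deleted:
            # Flag only; which document controls is a question for Legal.
            watch.append(f"{source} modifies deleted {provision} (§{section})")
            continue
        prior = state.get(provision)
        if prior and prior[0] != section:
            watch.append(f"{provision} moved from §{prior[0]} to §{section} in {source}")
        if action == "deleted":
            state.pop(provision, None)
            deleted.add(provision)
        else:
            deleted.discard(provision)  # a re-added provision is live again
            state[provision] = (section, source)
    return state, watch
```

Keying on the provision name rather than the section number is what lets a renumbered section surface as a watch item instead of appearing as two unrelated rows. Contradictory language still needs a close read of the text.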

---

## Mode 2: Provision trace

### Output format

Show only what changed. Omit any amendment that left the provision
untouched.

```markdown
# Provision Trace: [Provision name]
## [Counterparty] — [Agreement type]

---

### Original — [Base agreement date], §[X.X]
> "[exact quote]"

*Plain English:* [one sentence]

---

### Amendment [N] — [date], §[X.X]

**Was:**
> "[exact quote of prior language]"

**Now:**
> "[exact quote of replacement language]"

*What changed:* [one sentence — practical effect on the parties]

---

[Only subsequent amendments that touched this provision appear here.
All others are omitted.]

---

## Current controlling language

**§[X.X] — [source document, date]**
> "[exact quote]"

*Plain English:* [one sentence]

---

## Watch items
[Flags, inconsistencies, open questions — with section references.
Common items to check: whether the provision is subject to or carved
out of the liability cap; whether the section number shifted across
amendments; whether the amendment language conflicts with another
provision.]
```

If the provision was never amended after the base agreement:
> "This provision has not been modified by any amendment. Original
> language controls. §[X.X], base agreement, [date]."
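
The Was/Now pairs and the current language can be built in one pass. A minimal sketch, assuming each version is a (source, section, text) tuple, `None` marks an amendment that left the provision untouched, and `text` is the full replacement language; `trace` and the dict keys are hypothetical.

```python
from typing import Optional

Version = tuple[str, str, Optional[str]]  # hypothetical: (source, section, text)


def trace(versions: list[Version]) -> tuple[list[dict], Version]:
    """Return (Was/Now steps, latest version); versions[0] is the base agreement."""
    current, *amendments = versions
    steps = []
    for source, section, text in amendments:
        if text is None:
            continue  # provision untouched: omit this amendment
        # "was" is the most recent language, not necessarily the base text.
        steps.append({"source": source, "section": section,
                      "was": current[2], "now": text})
        current = (source, section, text)
    return steps, current
```

An empty `steps` list is the never-amended case. An amendment that edits only part of a clause (for example, swapping one number) does not fit the full-text assumption and would need its edit applied to the prior language first.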

---

## Close with the next-steps decision tree

End with the next-steps decision tree per the `## Outputs` section of CLAUDE.md. Customize the options to what this skill just produced: the five default branches (draft the X, escalate, get more facts, watch and wait, something else) are a starting point, not a fixed list. The tree is the output; the lawyer picks.

## What this skill does not do

- It does not determine which document controls in the event of a
  conflict between the base agreement and an amendment — that is a
  legal interpretation question. It flags conflicts and routes to Legal.
- It does not draft new amendments.
- It does not compare against the playbook in
  `~/.claude/plugins/config/claude-for-legal/commercial-legal/CLAUDE.md`;
  that is the vendor-agreement-review skill's job. This skill is purely
  historical.
- It does not infer what an amendment means if the language is
  ambiguous — it quotes exactly and flags ambiguity for Legal.
