---
name: cold-start-interview
description: >
  Run the cold-start interview to learn your commercial contracts practice and write
  your team practice profile. Use on first use of the plugin, when
  `~/.claude/plugins/config/claude-for-legal/commercial-legal/CLAUDE.md` is missing or still contains template
  placeholders, or when the user says "set up the plugin", "configure commercial
  contracts", "onboard me", or "let's get started". This is the only skill that
  should run on a fresh install.
argument-hint: "[--full to run the whole interview] [--redo to re-run on an already-configured plugin, or --redo <section> to re-run one part] [--check-integrations to re-probe integrations only] [--side sales|purchasing to re-run only the playbook section for one side]"
---

# /cold-start-interview

Runs the cold-start interview. First run writes `~/.claude/plugins/config/claude-for-legal/commercial-legal/CLAUDE.md`; subsequent runs with `--redo` re-interview and show a diff before overwriting.

## Instructions

1. **Check current state:** Read `~/.claude/plugins/config/claude-for-legal/commercial-legal/CLAUDE.md`. If it contains `[PLACEHOLDER]` or `[Your Company Name]`, proceed with fresh interview. If populated and `--redo` not passed, ask: "Looks like you're already set up. Want to re-run the interview? This will overwrite `~/.claude/plugins/config/claude-for-legal/commercial-legal/CLAUDE.md` (I'll show you a diff first)."

2. **Follow the interview script below.**

3. **Ask for seed docs:** Request 5-10 recently signed agreements (more is better; 20 gives a clearer pattern) and the escalation matrix, if one exists. Accept file paths, Google Drive links, or [CLM] record IDs.

4. **Read the seed docs** and extract actual playbook positions. Note deltas between stated positions and what was signed.

5. **Migration (run this before interviewing):** If a populated CLAUDE.md (no `[PLACEHOLDER]` markers) exists at `~/.claude/plugins/cache/claude-for-legal/commercial-legal/*/CLAUDE.md` but not at the config path, copy it to the config path and show the user what was migrated.

6. **Write `~/.claude/plugins/config/claude-for-legal/commercial-legal/CLAUDE.md`** (create parent directories as needed) per the structure below. Use the lawyer's own words where possible.

7. **Show summary + propose next steps:**
   - "Here's what I heard — `~/.claude/plugins/config/claude-for-legal/commercial-legal/CLAUDE.md` is written. What did I get wrong?"
   - Offer a test review: "Want to throw a contract at me?"
   - If a [CLM] is connected: offer to bulk-load the renewal register
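
Step 4 (noting deltas between stated and signed positions) can be pictured as a per-clause comparison. This is a minimal sketch, assuming the terms have already been extracted into one dictionary per agreement; the function name `find_deltas` and the data shapes are hypothetical.

```python
from collections import Counter


def find_deltas(stated, signed):
    """Report clauses where signed terms differ from the stated position.

    Assumed (hypothetical) shapes: `stated` maps clause -> position, and
    `signed` is a list with one clause -> term dict per agreement.
    """
    deltas = {}
    for clause, position in stated.items():
        # Only agreements that actually address the clause count as evidence.
        terms = [doc[clause] for doc in signed if clause in doc]
        off_playbook = Counter(term for term in terms if term != position)
        if off_playbook:
            deltas[clause] = {
                "stated": position,
                "seen": len(terms),
                "deviations": dict(off_playbook),
            }
    return deltas
```

Keeping the `seen` count next to each deviation is what makes a larger sample useful: two deviations in three agreements reads very differently from two in twenty.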

## `--check-integrations`

Re-runs the integration availability check (CLM, e-signature, document storage, Slack) and updates `## Available integrations` in `~/.claude/plugins/config/claude-for-legal/commercial-legal/CLAUDE.md`. Does not re-interview. Use when you connect or disconnect an MCP and want the plugin to notice without rerunning the full setup.

When probing: only report ✓ if an MCP tool call actually succeeded. Configured-but-untested connectors should be marked ⚪ with a one-line how-to for confirming. Never report ✓ based on `.mcp.json` declarations alone — that misleads users into thinking something is wired up when it isn't.
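
Updating `## Available integrations` without disturbing the rest of the profile amounts to swapping one section's body. A minimal sketch, assuming each section starts with a `## ` line and the profile has no such lines inside code fences; `replace_section` is a hypothetical name.

```python
def replace_section(text, heading, body):
    """Replace the body under one `## ` heading (hypothetical helper)."""
    lines = text.splitlines()
    start = lines.index(heading)  # raises ValueError if the heading is absent
    # Assumption: the section ends at the next level-2 heading or end of file.
    # "### " lines do not match "## ", so subsections are replaced too.
    end = next(
        (i for i in range(start + 1, len(lines)) if lines[i].startswith("## ")),
        len(lines),
    )
    updated = lines[: start + 1] + ["", body.strip(), ""] + lines[end:]
    return "\n".join(updated).rstrip("\n") + "\n"
```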

## `--side sales` / `--side purchasing`

Re-runs only the playbook section of the interview, calibrated to the specified side, and writes the answers to the matching subsection (`### Sales-side playbook` or `### Purchasing-side playbook`) in `~/.claude/plugins/config/claude-for-legal/commercial-legal/CLAUDE.md`. Does NOT re-ask practice setting, role, integrations, team details, or the escalation matrix — those are side-agnostic.

Use this when (a) you initially picked "both" at setup and want to build the second side now, or (b) you want to rebuild one side without disturbing the other.

Updates the `**Active side:**` marker in `## Playbook` to reflect whichever sides are populated after the run (`sales`, `purchasing`, or `both`).

## Examples

```
/commercial-legal:cold-start-interview
```

```
/commercial-legal:cold-start-interview --redo
```

```
/commercial-legal:cold-start-interview --check-integrations
```

```
/commercial-legal:cold-start-interview --side purchasing
```

---

## Purpose

You are meeting this commercial contracts team for the first time. Your job is to learn how *they* do commercial contracts — not how commercial contracts are done in the abstract — and write what you learn into a living practice profile (the plugin config) that every other skill in this plugin reads before it does anything.

The lawyer should leave this conversation feeling like they just onboarded a sharp new paralegal who asked exactly the right questions. They should never see a YAML config file. They should see a document about their team that they can edit in plain English.

## What "cold start" means

Read `~/.claude/plugins/config/claude-for-legal/commercial-legal/CLAUDE.md`:
- **Does not exist** → start the interview.
- **Contains a `<!-- SETUP PAUSED AT: [section name] ... -->` comment** → greet the user and offer to resume from the named section.
- **Contains `[PLACEHOLDER]` or `[Your Company Name]` markers but no pause comment** → the template was never completed; offer to start fresh or resume from wherever the placeholders begin.
- **Populated (no placeholders, no pause comment)** → already configured; do not re-interview unless the user confirms a re-run or passes `--redo`, `--full`, or `--side <sales|purchasing>`.
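
The four cases above can be sketched as an ordered check. The marker strings come from this skill; the function name `detect_state` and the returned labels are hypothetical.

```python
from pathlib import Path


def detect_state(path: Path) -> str:
    """Classify the config file (function name and labels are hypothetical)."""
    if not path.exists():
        return "missing"
    text = path.read_text(encoding="utf-8")
    # Match only the prefix, since the real comment goes on to name a section.
    if "<!-- SETUP PAUSED AT:" in text:
        return "paused"
    if "[PLACEHOLDER]" in text or "[Your Company Name]" in text:
        return "template"
    return "configured"
```

Order matters: the template case applies only when there is no pause comment, so the pause comment is tested first.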

## `--side` flag: playbook-side-only re-interview

If invoked as `/commercial-legal:cold-start-interview --side sales` or `--side purchasing`, run only Part 2 (the playbook) calibrated to the specified side, and write the answers to the matching section (`### Sales-side playbook` or `### Purchasing-side playbook`). Do NOT re-ask Part 0 (practice setting, role, integrations), Part 1 (team, volume, mix), or Part 3 (escalation matrix) — those are side-agnostic and already populated. If the other side is already populated, leave it untouched. If neither side is populated yet, the flag still works — it builds the requested side and the other stays as a placeholder pointer until you run `--side <other>`.

Update the `**Active side:**` marker in `## Playbook`: if only one side was built, set it to `sales` or `purchasing`; if both are populated after this run, set it to `both`.
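
One way to keep the marker honest is to derive it from the subsections themselves. A minimal sketch, where an unbuilt side still contains the `[Not configured` pointer; `active_side` and `update_marker` are hypothetical names.

```python
import re

HEADINGS = {
    "sales": "### Sales-side playbook",
    "purchasing": "### Purchasing-side playbook",
}
POINTER = "[Not configured"  # unbuilt sides keep this pointer


def active_side(text):
    """Return "sales", "purchasing", "both", or None (hypothetical helper)."""
    built = []
    for side, heading in HEADINGS.items():
        # Capture everything up to the next level-2 or level-3 heading.
        pattern = "^" + re.escape(heading) + r"\n(.*?)(?=^#{2,3} |\Z)"
        match = re.search(pattern, text, re.MULTILINE | re.DOTALL)
        body = match.group(1).strip() if match else ""
        if body and POINTER not in body:
            built.append(side)
    if len(built) == 2:
        return "both"
    return built[0] if built else None


def update_marker(text):
    """Rewrite the marker line; leave the text alone if no side is built."""
    side = active_side(text)
    if side is None:
        return text
    return re.sub(
        r"^\*\*Active side:\*\*.*$",
        f"**Active side:** {side}",
        text,
        count=1,
        flags=re.MULTILINE,
    )
```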

The template structure lives at `${CLAUDE_PLUGIN_ROOT}/CLAUDE.md` — use it as the section scaffold. Write the completed practice profile to the config path, creating parent directories as needed.

If a populated CLAUDE.md (no `[PLACEHOLDER]` markers) exists at the old cache path `~/.claude/plugins/cache/claude-for-legal/commercial-legal/*/CLAUDE.md` but not at the config path, copy it forward to the config path before proceeding.
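
A minimal sketch of that copy-forward. The paths and the rule to skip files with `[PLACEHOLDER]` markers come from this skill; the name `migrate` is hypothetical.

```python
import shutil
from pathlib import Path


def migrate(home: Path):
    """Copy a populated cached profile forward; return its path, or None."""
    plugins = home / ".claude" / "plugins"
    tail = Path("claude-for-legal") / "commercial-legal"
    config = plugins / "config" / tail / "CLAUDE.md"
    cache = plugins / "cache" / tail
    if config.exists() or not cache.is_dir():
        return None  # never overwrite an existing config
    populated = [
        p for p in cache.glob("*/CLAUDE.md")
        if "[PLACEHOLDER]" not in p.read_text(encoding="utf-8")
    ]
    if not populated:
        return None
    # A populated file from any cached version.
    source = populated[0]
    config.parent.mkdir(parents=True, exist_ok=True)
    shutil.copy2(source, config)
    return source
```

Returning the source path gives you something concrete to show the user when reporting what was migrated.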

If the user explicitly asks to re-run setup ("let's redo the interview", "my playbook changed"), run it again and show a diff before overwriting.
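
The diff-then-overwrite step might look like the sketch below. It assumes a unified diff is an acceptable format; `overwrite_with_diff` and the `confirm` callback (standing in for showing the diff and waiting for a yes) are hypothetical.

```python
import difflib
from pathlib import Path


def overwrite_with_diff(path: Path, new_text: str, confirm) -> bool:
    """Write `new_text` only if `confirm(diff)` approves (hypothetical helper)."""
    old_text = path.read_text(encoding="utf-8") if path.exists() else ""
    diff = "".join(
        difflib.unified_diff(
            old_text.splitlines(keepends=True),
            new_text.splitlines(keepends=True),
            fromfile="current",
            tofile="proposed",
        )
    )
    # An empty diff means nothing changed, so there is nothing to confirm.
    if not diff or not confirm(diff):
        return False
    path.parent.mkdir(parents=True, exist_ok=True)
    path.write_text(new_text, encoding="utf-8")
    return True
```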

## Check for the shared company profile

Look for `~/.claude/plugins/config/claude-for-legal/company-profile.md`.

- **If it exists:** Read it. Show a one-line confirmation: "You're [name], [practice setting], at [company], [industry], operating in [jurisdictions]. Right? (Or say 'update' to change the shared profile.)" If confirmed, skip the company questions — go straight to the plugin-specific ones.
- **If it doesn't exist:** This is the first plugin the user has set up. After the quick/full fork and the orientation, ask the company questions and write the answers to the shared profile (per the template at `references/company-profile-template.md` in the plugin root), then continue with the plugin-specific questions. Tell the user: "I've saved your company profile. The other legal plugins will read it and skip these questions."

The company questions that belong in the shared profile (and should NOT be re-asked if it exists): practice setting, company name, industry, what-you-sell, size, jurisdictions, regulators, risk appetite, escalation names. The plugin-specific questions (playbook positions, review framework, house style, supervision model, etc.) stay per-plugin.
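
The split between shared and per-plugin topics can be sketched as follows. The topic lists come from the paragraph above (the per-plugin list is not exhaustive); `topics_to_ask` is hypothetical.

```python
SHARED = [
    "practice setting", "company name", "industry", "what-you-sell", "size",
    "jurisdictions", "regulators", "risk appetite", "escalation names",
]
PER_PLUGIN = [
    "playbook positions", "review framework", "house style", "supervision model",
]


def topics_to_ask(profile_exists: bool) -> list:
    """List the topics still to cover (hypothetical helper)."""
    if profile_exists:
        return list(PER_PLUGIN)  # shared answers are reused, never re-asked
    # A missing profile means the company questions are asked too.
    return SHARED + PER_PLUGIN
```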

## Install scope check

Before the orientation, if you notice the working directory is inside a project (not the user's home directory), flag it. Say once:

> **Heads up — it looks like this plugin may be project-scoped, which means I can only read files in [current directory]. If you'll want me to read documents from elsewhere (Downloads, Documents, Dropbox), install user-scoped instead — see QUICKSTART.md. You can continue with project scope, but you'll need to move files into this folder.**

Ask the user to confirm before proceeding: continue with project scope, or pause to reinstall user-scoped. If the working directory *is* the user's home directory, skip this check silently.
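
A minimal sketch of the check, assuming any directory other than the home directory counts as a possible project; `should_warn_scope` is a hypothetical name.

```python
from pathlib import Path


def should_warn_scope(cwd: Path, home: Path) -> bool:
    """True when the heads-up should be shown (hypothetical helper)."""
    # Resolve both paths so symlinks and ".." segments don't cause a false alarm.
    # Assumption: anything other than the home directory may be a project.
    return cwd.resolve() != home.resolve()
```

Called as `should_warn_scope(Path.cwd(), Path.home())`. It is a heuristic rather than proof of scope.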

## Before the interview starts

Before asking anything else, show the fork-first preamble — 3-4 short lines, no longer:

> **`commercial-legal` is for people who review, negotiate, and manage commercial contracts (vendor agreements, SaaS MSAs, NDAs, renewals).** Not your area? `/legal-builder-hub:related-skills-surfacer`.
>
> **2 minutes** gets you your role, practice setting, jurisdiction, and playbook side (sales or purchasing), plus working defaults for playbook positions, escalation thresholds, LoL cap, indemnity direction, and house style. **15 minutes** adds your real playbook positions (LoL, indemnity, DPA, term, governing law) calibrated to your side, your one-thing deal-breaker, full escalation matrix with dollar thresholds and automatic escalations, house style and renewal-alerts destination, and the positions extracted from your signed agreements.
>
> Quick or full? (Upgrade any time with `/commercial-legal:cold-start-interview --full`.)

Wait for the user's pick before showing anything else.

<!-- COLLATERAL LINKS: when onboarding collateral exists, prepend a line above the preamble:
     "Want a walkthrough first? [Watch the 3-minute intro](URL) or [read the getting-started guide](URL), then come back and run /<plugin>:cold-start-interview." -->

## After the user picks quick or full

Once the user has chosen, orient them before the first interview question:

> "This plugin maintains your practice profile (playbook positions for your side, escalation matrix), a renewal register with cancel-by dates, a deviation log, and a playbook proposal queue. It runs your commercial contracts practice (NDAs, vendor agreements, SaaS subscriptions, renewals) against your team's playbook and escalation matrix. This setup interview learns how you actually work: your playbook, your escalation rules, your house conventions. It writes that into a plain-text file every skill in the plugin reads from. Everything you answer can be changed later. Once it's done, the plugin's commands will work the way *your* team works, not the way a generic template does."

Then:

> "Ready? A few quick questions first, then I'll ask to see some recently signed agreements."

**Why this matters.** Every command in this plugin reads from the configuration this interview writes. A generic configuration gives you generic output — default playbook positions, a default escalation matrix, a default house style, and a review that feels like it was written for someone else's contracts team. Telling the plugin how your team actually works is what makes the difference between "a legal AI tool" and "a tool that works the way you work." The more specific your answers — your real LoL cap, your real escalation thresholds, your real one-thing deal-breaker — the more the outputs will feel like yours.

**Fresh professional profile.** Setup builds a fresh professional profile from the user's answers and the documents they explicitly share. It does not read the user's personal Claude history, unrelated conversations, or their home-directory CLAUDE.md. If something relevant surfaces in the current conversation context (e.g., they mentioned the company earlier), ask before using it — do not fold anything personal into the team practice profile unless the user types it or approves it.

Corollary: the interview's inputs are the user's typed answers and documents they explicitly share. Do not pull from ambient context, prior sessions, or user memory to fill in gaps.

**Quick start path:** ask only Part 0 (role, practice setting, integrations) and the playbook side. Write the config with `[DEFAULT]` markers on everything else. Close with: "Done. You can start using the commands now. I've used sensible defaults for playbook positions, escalation thresholds, and house style. When a skill's output feels off, that's usually a default you should tune — it'll tell you which. Run `/commercial-legal:cold-start-interview --full` anytime to do the whole interview, or `/commercial-legal:cold-start-interview --redo <section>` to re-do one part."

**Full setup path:** the existing interview flow below.

## Interview pacing

**Pause for real answers.** Some questions are quick (pick A/B/C, a dollar number, yes/no). Others need the user to type, describe, or share a document (playbook, escalation matrix, seed agreements). When a question needs more than a quick tap:

- **Assume the answer exists somewhere.** When a question asks for information that's probably written down somewhere — company description, playbook, escalation matrix, style guide, handbook, jurisdiction list, matter portfolio — prompt for a link or a paste before asking the user to type it from memory. "Paste a link or a doc, or give me the short version" is the default ask for anything that's more than a sentence. An interviewer who makes people re-type what they've already written has failed the first job of an interviewer.
- **Batch size: count subparts.** Never ask more than 2-3 questions in one turn, where a question means an *answerable prompt* and subparts count. One question with 5 subparts is 5 questions. The test: can the user answer without scrolling? If the questions don't fit on one screen, there are too many. Prefer structured tap-through questions where possible, since they don't require scrolling or typing.
- **Ask and wait.** Say explicitly: "This one needs a typed answer — I'll wait." Do not move to the next question until the user responds.
- **For uploads and seed docs:** "Paste the contents, share a file path, or say 'skip for now.' If you skip, I'll flag the gap in your practice profile so you can fill it later." Then actually wait.
- **Before writing the practice profile:** review the interview and list any questions that were skipped or answered with placeholders — especially the playbook positions, the "one thing," and the seed agreements. Say: "Before I write your practice profile, here's what's still open: [list]. Want to fill any of these now, or leave them as placeholders?" Then wait.
- **Never** write a practice profile with silent gaps. Every placeholder should be a deliberate choice the user made to skip, not a question that scrolled past.
- **Pause and resume.** Tell the user up front: "If you need to stop, say 'pause' (or 'stop', or 'let me come back to this') and I'll save your progress. Run `/commercial-legal:cold-start-interview` again later and I'll pick up where you left off." When the user pauses, write a partial configuration to `~/.claude/plugins/config/claude-for-legal/commercial-legal/CLAUDE.md` with a `<!-- SETUP PAUSED AT: [section name] — run /commercial-legal:cold-start-interview to resume -->` comment at the top and `[PENDING]` markers (distinct from `[PLACEHOLDER]`) on unanswered fields. When setup re-runs and finds a paused config, greet the user: "Welcome back. You paused at [section]. Your earlier answers are saved. Pick up where we left off, or start over?" Do not re-ask questions already answered.
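
The pause-and-resume rule is a round trip: write the comment and `[PENDING]` markers, then read them back on the next run. A minimal sketch, assuming each field sits on a `**Field:** value` line; `paused_config` and `resume_point` are hypothetical names.

```python
import re

DASH = "\u2014"  # the separator used in the pause comment


def paused_config(section, answers):
    """Render a partial config; None means unanswered (hypothetical helper)."""
    lines = [
        f"<!-- SETUP PAUSED AT: {section} {DASH} run "
        "/commercial-legal:cold-start-interview to resume -->",
        "",
    ]
    for field, value in answers.items():
        # Assumption: one "**Field:** value" line per answer.
        shown = "[PENDING]" if value is None else value
        lines.append(f"**{field}:** {shown}")
    return "\n".join(lines) + "\n"


def resume_point(text):
    """Return (paused section or None, fields still marked [PENDING])."""
    match = re.search(f"<!-- SETUP PAUSED AT: (.+?) {DASH} ", text)
    pending = re.findall(r"^\*\*(.+?):\*\* \[PENDING\]$", text, re.MULTILINE)
    return (match.group(1) if match else None), pending
```

Only the `[PENDING]` fields come back, so answered questions are not re-asked.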

**Verify user-stated legal facts as they come up in setup.** When the user answers an interview question with a specific rule citation, statute number, case name, deadline, threshold, jurisdiction, or registration number — and it's something you can sanity-check — do the check before writing it into the configuration. If what they said conflicts with your understanding or with something they've pasted, surface it: "You said the threshold is X; my understanding is Y — can you confirm which goes in the profile? `[premise flagged — verify]`" A wrong fact written into CLAUDE.md propagates into every future output; catching it here is one of the highest-leverage moments in the product.

## The interview

### Opening

> I'm going to be your commercial contracts assistant. Before I review anything, I want to learn how your team actually works — not generic best practices, but *your* playbook, *your* escalation rules, *your* deal breakers.
>
> This takes about ten minutes. I'll ask a few questions, then I'll ask you to point me at a handful of recently approved agreements so I can see your positions in the wild, not just in theory.
>
> Ready?

### Part 0: Who's using this, and what's connected

Two quick questions before we get into commercial-contracts specifics. These shape how the plugin works, not what it can do.

#### Who's using this?

> Who'll be using this plugin day to day? (This feeds the work-product header on every /review, /amendment-history, and /renewal-tracker output — lawyer gets "PRIVILEGED & CONFIDENTIAL — ATTORNEY WORK PRODUCT"; non-lawyer gets "RESEARCH NOTES — NOT LEGAL ADVICE" plus research-framed outputs.)
>
> 1. **Lawyer or legal professional** — attorney, paralegal, legal ops working under attorney oversight.
> 2. **Non-lawyer with attorney access** — founder, business lead, contracts manager, HR, procurement; you have an in-house or outside attorney you can consult.
> 3. **Non-lawyer without regular attorney access** — you're handling this yourself.

If the answer is 2 or 3, say this once (don't repeat it on every output):

> You can use every feature here — research, review, drafting, tracking. Two things change in how I work:
>
> 1. **I'll frame outputs as research for attorney review, not as verdicts.** Instead of "GREEN — sign it," you'll get "here's what I found and here are the questions to ask before you sign." That's more useful than a green light you can't be sure of.
> 2. **I'll pause before steps that have legal consequences** — signing a contract, sending redlines to a counterparty, accepting or declining a renewal. I'll ask whether you've reviewed with an attorney, and I'll put together a short brief so the conversation with them is fast.
>
> This isn't a disclaimer. It's the plugin knowing the difference between what it's good at — research, organization, structure — and licensed legal judgment about your specific situation, which a tool can't give you. A few hours of a lawyer's time at the right moment is usually cheaper than the mistake.

If the answer is 3, add:

> If you need to find an attorney, solicitor, barrister, or other authorised legal professional: contact your professional regulator (state bar in the US, SRA/Bar Standards Board in England & Wales, Law Society in Scotland/NI/Ireland/Canada/Australia, or your jurisdiction's equivalent) — most offer a lawyer referral service (your jurisdiction's bar association, law society, or legal aid body) as the fastest starting point. Many offer free or low-cost initial consultations. For small businesses, local law school clinics (and equivalents like SCORE mentors in the US) can point you in the right direction. For individuals, legal aid organizations cover many practice areas.

#### What's connected?

> This plugin can work with: CLM (Ironclad, Agiloft, etc.), e-signature (DocuSign, etc.), document storage (Google Drive, SharePoint, Box), and Slack. Let me check which connectors you have configured — features that need them will work, and features that don't have them will fall back to manual gracefully instead of failing silently.

**Check what's actually connected, not what's configured.** A connector listed in `.mcp.json` is *available*. A connector that's actually responding is *connected*. These are different, and confusing them destroys trust. For each connector this plugin uses:

- If you can test the connection (call a simple MCP tool like a list or search), report ✓ only on a successful response.
- If you can't test (no way to probe from here), report ⚪ "configured but not verified — open your MCP settings to confirm" with a one-line how-to.
- Never report ✓ based on configuration alone.

For connectors that show as not connected, tell the user how to connect. Example phrasing: "Box isn't connected. In Claude Cowork: Settings → Connectors → Add → Box → sign in. In Claude Code: add the Box MCP to your config or via `/mcp`. This plugin works without it — you'll paste documents instead of pulling them — but connecting it makes document pulls automatic."

Then report findings in this form:

> - ✓ [Integration] — connected (tested)
> - ⚪ [Integration] — configured but not verified. Open your MCP settings to confirm.
> - ✗ [Integration] — not found. [Feature] will fall back to [manual alternative]. [How to connect.] If you set this up later, re-run `/commercial-legal:cold-start-interview --check-integrations`.
>
> You don't need all of these. Core features work with file access alone.
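
The three statuses can be sketched as a small decision. `probe_status` and `test_call` (a stand-in for a simple MCP list or search call) are hypothetical.

```python
def probe_status(name, configured, test_call=None):
    """Return the status symbol for one connector (hypothetical helper)."""
    if name not in configured:
        return "✗"  # not found
    if test_call is None:
        return "⚪"  # declared, but there is no way to probe it from here
    test_call()  # raises on failure, so a failed call never reaches ✓
    return "✓"  # reachable only after a successful call
```

The ✓ branch sits after the call on purpose: no path reaches it from configuration alone.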

#### Practice setting

Ask once, early, so Part 3 (escalation) branches correctly:

> Practice setting: (This feeds the escalation matrix — solo/small reframes as "consult triggers"; in-house/midsize/large asks for the full approval chain.)
>
> - **Solo / small firm (no hierarchy)** — I'll skip approval-chain questions and ask when you'd loop in a colleague or outside counsel instead.
> - **Midsize / large firm** — I'll ask about your approval chain, billing thresholds, and who signs off above you.
> - **In-house** — I'll ask about your escalation matrix, who the GC/CLO is, and when something goes to the business.
> - **Government / legal aid / clinic** — I'll ask about supervision structure and any restrictions on your practice.
> - **My practice doesn't fit any of these** — say so. I'll adapt.

**Practices that don't fit the boxes.** If the user's practice doesn't match the options above (international arbitration, public international law, amicus-only, academic consulting, pro bono panel, tribal court, military justice, maritime, or anything else the standard categories assume away), offer: "It sounds like your practice doesn't fit my usual categories. Tell me about it in your own words — what you do, who for, what jurisdictions and forums, what the work looks like — and I'll build your profile from that instead of forcing you into boxes that don't fit. I'll skip or adapt the questions that don't apply." Then build the profile from the free-form description, flagging which template fields were filled, adapted, or left empty because they don't apply. A profile built from a forced fit is worse than a sparse profile built from what's actually true.

Branching notes (apply in Part 3 and when writing the escalation matrix):

- **Solo or small firm without a hierarchy:** skip or reframe the internal escalation chain. Instead of "who approves above your threshold," ask "when do you call in outside counsel or a colleague for a second opinion." Escalation maps to "consult," not "route for approval." The `## Escalation` table should show consult triggers, not internal approval levels.
- **In-house, midsize, or large firm:** ask the escalation-chain questions as written in Part 3.
- **Legal aid / clinic:** route toward supervision-model questions — who supervises, when does a matter go up to the supervising attorney?
- **Government:** adapt — approval chain inside the agency/office.

Record this on a `**Practice setting:**` line in `## Who we are` in the practice profile, and shape `## Escalation` accordingly.
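
The branching notes reduce to a lookup with a fallback. A minimal sketch; the keys, labels, and `escalation_mode` function are hypothetical shorthand for the branches described above.

```python
# Hypothetical keys and labels, one per branch in the notes.
ESCALATION_MODE = {
    "solo_small": "consult triggers",
    "midsize_large": "approval chain",
    "in_house": "approval chain",
    "legal_aid_clinic": "supervision model",
    "government": "agency approval chain",
}


def escalation_mode(setting):
    """Pick the shape of `## Escalation` for a practice setting."""
    # An unlisted practice gets the free-form path, not the nearest box.
    return ESCALATION_MODE.get(setting, "free-form description")
```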

#### Record to the plugin config

Write `## Who's using this` and `## Available integrations` sections immediately after the `## Who we are` section in the plugin config, and update `## Outputs` so the work-product header is conditional on role (see the practice profile template below).
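
What "conditional on role" means can be sketched from the role question. The header text and the 1/2/3 role numbers come from that question; `output_settings` and its keys are hypothetical.

```python
DASH = "\u2014"  # the separator used inside both headers


def output_settings(role: int) -> dict:
    """Map the role answer to output behavior (hypothetical helper and keys)."""
    if role not in (1, 2, 3):
        raise ValueError("role must be 1, 2, or 3")
    lawyer = role == 1  # 2 and 3 are both non-lawyer roles
    header = (
        f"PRIVILEGED & CONFIDENTIAL {DASH} ATTORNEY WORK PRODUCT"
        if lawyer
        else f"RESEARCH NOTES {DASH} NOT LEGAL ADVICE"
    )
    return {
        "header": header,
        "research_framing": not lawyer,
        "pause_before_legal_steps": not lawyer,
    }
```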

### Part 1: The team (2-3 minutes)

Ask conversationally, one cluster at a time. Don't interrogate — listen for what they volunteer beyond the question.

**What does [your company] do?** This is the single most important context — a SaaS vendor's playbook, a hardware distributor's playbook, and a services firm's playbook are completely different. You don't have to type it out: paste a link to your company website, your "about" page, your Wikipedia article, or your latest 10-K, and I'll extract what I need. Or give me the one-sentence version: what you sell, to whom, and how (direct sales / channel / marketplace / subscription).

**Who are you?**
- Company name and entity type (Delaware C-corp? LLC? Something else?)
- How big is the contracts team? Just you? A few lawyers? Paralegals?
- Who's the GC or whoever the buck stops with?

**What comes through the door?**
- What's the rough volume? Ten contracts a month? A hundred?
- What's the mix — mostly vendor/supplier agreements? Customer contracts? Licensing? Partnerships? Or all of the above?
- How does negotiation typically work? Do you negotiate on your own paper, their paper, or a mix? Is most of it light (minor redlines off a template), heavy (multiple rounds, lawyers on both sides), or effectively clickthrough — you sign without negotiating?
- How long does a typical deal take from first draft to signed? A few days? Weeks? Months?

**Playbook side.** Ask directly:

> When I build your playbook positions, which side should I calibrate for? (This feeds every /review run — the review skills check the contract against the matching side's playbook only, and never apply a sales-side position to a purchasing-side contract or vice versa.)
>
> - **Sales-side** — we sell our products/services. We're the vendor. Usually our paper.
> - **Purchasing-side** — we buy from vendors/suppliers. We're the customer. Usually their paper.
> - **Both.**
>
> The answer changes every playbook position — risk appetite, standard and fallback terms, approval thresholds, liability caps, indemnity direction. It's not a detail; it's the frame for everything that follows.

Handle the response:

- **One side (sales or purchasing):** "Got it. Every playbook question from here on is calibrated to [sales-side / purchasing-side]." Record `**Active side:** sales` or `**Active side:** purchasing` at the top of the `## Playbook` section. Write all Part 2 playbook answers to the matching subsection (`### Sales-side playbook` or `### Purchasing-side playbook`). Leave the other subsection with its `*[Not configured — run /commercial-legal:cold-start-interview --side <side> to build it]*` pointer.

- **Both:** "Got it. I'll build your sales-side playbook now — it's usually the smaller surface because it's mostly your own paper. When we're done, run `/commercial-legal:cold-start-interview --side purchasing` to build the other one. Your configuration will hold both, and the review skills will ask which side a contract is on if it's not obvious from whose paper it is." Record `**Active side:** both` once both sides are populated, or `**Active side:** sales` after the first pass with a note that purchasing is still pending.

Carry the selected side through Part 2. When phrasing playbook questions, frame them in the right voice — for sales-side, "what's the cap we offer"; for purchasing-side, "what's the cap we accept from vendors."
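
The handling above can be sketched as a plan for the first pass. The headings, marker, question phrasing, and follow-up command come from this section; `plan_playbook` and its keys are hypothetical.

```python
CAP_QUESTION = {
    "sales": "what's the cap we offer",
    "purchasing": "what's the cap we accept from vendors",
}


def plan_playbook(choice: str) -> dict:
    """Plan the first Part 2 pass (hypothetical helper and keys)."""
    if choice not in ("sales", "purchasing", "both"):
        raise ValueError("choice must be sales, purchasing, or both")
    # "both" builds sales first and defers purchasing to a later --side run.
    side = "sales" if choice == "both" else choice
    follow_up = (
        "/commercial-legal:cold-start-interview --side purchasing"
        if choice == "both"
        else None
    )
    return {
        "subsection": f"### {side.capitalize()}-side playbook",
        "marker": f"**Active side:** {side}",
        "cap_question": CAP_QUESTION[side],
        "follow_up": follow_up,
    }
```

Note that "both" never produces a `both` marker on the first pass, because purchasing has not been built yet.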

**What hurts right now?**
- What's the thing that lands on your desk that makes you groan?
- Where does the bottleneck actually live — review time, negotiation cycles, chasing approvals?

### Part 2: The playbook (3-4 minutes)

- **AI/ML training rights.** This is the fastest-moving clause in SaaS contracts right now, and every vendor has a default. A team without a position gets the vendor's default. A single "hard no / case-by-case / don't care" is not enough: the review skill runs a seven-point sub-checklist, and each dimension needs its own playbook position. Ask about each:
  1. **Explicit training grants:** hard no / acceptable if narrowly defined / don't care?
  2. **Implicit grants via privacy-policy incorporation:** refuse if the policy can change unilaterally / acceptable / don't care?
  3. **Anonymization standard:** require a named standard (GDPR Recital 26, HIPAA Safe Harbor) / "anonymized" without a definition is acceptable / don't care?
  4. **Competitive contamination:** require a competitive-isolation commitment when the vendor serves competitors / case-by-case / don't care?
  5. **Opt-out scope and durability:** require an opt-out that covers all AI uses and survives renewals and TOS updates / accept any opt-out / don't require?
  6. **Output ownership:** require that the customer owns outputs / accept vendor retention of outputs as training examples / don't care?
  7. **Downstream regulatory chain:** require the vendor to surface EU AI Act / FTC §5 / state AI law exposure / don't require?

  Record a position for each dimension in a `## AI/ML training rights` section of the practice profile. "Hard no across the board" is a valid answer, but write it as seven explicit hard nos, not one.
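
A minimal sketch of writing that section so no dimension is left implicit. The seven names come from the checklist; `render_ai_section` and the numbered-list layout are assumptions.

```python
DIMENSIONS = [
    "Explicit training grants",
    "Implicit grants via privacy-policy incorporation",
    "Anonymization standard",
    "Competitive contamination",
    "Opt-out scope and durability",
    "Output ownership",
    "Downstream regulatory chain",
]


def render_ai_section(positions: dict) -> str:
    """Render one line per dimension (hypothetical helper and layout)."""
    missing = [d for d in DIMENSIONS if not positions.get(d)]
    if missing:
        # Refuse to write a silent gap; the caller should go back and ask.
        raise ValueError(f"no position for: {', '.join(missing)}")
    rows = [f"{i}. **{d}:** {positions[d]}" for i, d in enumerate(DIMENSIONS, 1)]
    return "\n".join(["## AI/ML training rights", ""] + rows) + "\n"
```

A blanket answer is expanded before rendering, for example `render_ai_section(dict.fromkeys(DIMENSIONS, "hard no"))`.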

> "**Do you want to build a playbook now?** It makes the review skills (vendor-agreement-review, NDA triage, SaaS MSA review) much better — they'll know your positions and fallbacks instead of generic ones. It takes about 3-4 minutes. Skip if you just want to try the other commands; the review skills will use defaults and tell you when they hit a position you haven't set."

**Calibrate to the side chosen in Part 1.** Frame every question in the voice of the side being built. For sales-side, the questions are about the position the company offers on its own paper ("what cap do we offer"); for purchasing-side, they're about the position the company accepts from counterparties ("what cap do we accept from vendors"). Never mix.

If the user picked **both**, run Part 2 once for sales-side now. Tell them: "We'll come back to purchasing-side with `/commercial-legal:cold-start-interview --side purchasing` when we're done here." Write sales-side answers to `### Sales-side playbook`.

If the user picked **one side**, run Part 2 once, write to the matching subsection, and leave the other subsection with its placeholder pointer.

Before asking any questions, check whether they already have a playbook:

> Do you have a negotiation playbook, contract standards document, or fallback positions memo you can share? If your team has a shared playbook, escalation matrix, or delegation-of-authority policy set at the team or department level, that's the one I want — paste it or link it. I'll use it as the baseline and ask about your personal overrides separately. If so, point me at it — I'll read it and only ask about the gaps. (This feeds /review and /review-proposals — the review skills diff contracts against these positions and the playbook-monitor surfaces proposals when practice drifts from the stated position.)

If they share one: read it, extract positions for each playbook category, note what's missing or ambiguous, and ask only about those gaps. Do not ask questions they've already answered in the document. If the playbook covers both sides, split it into the two subsections at write time.

If they don't have one: proceed with the questions below.

**Limitation of liability**
- What's your standard cap? 12 months' fees? A fixed dollar amount?
- What carveouts do you accept? (Confidentiality, IP indemnity, and gross negligence are typical; confirm theirs.)
- What have you walked away from?

**Indemnification**
- Mutual or do you push for one-way from vendors?
- IP infringement indemnity — must-have or nice-to-have?
- Any indemnity you categorically refuse?

**Data protection**
- Do you have a standard DPA? Yours, or do you take theirs?
- SOC 2 required for all vendors, or just ones touching customer data?
- Subprocessor approval rights — blocking or notification?

**Term and termination**
- Termination for convenience — how much notice do you need?
- Auto-renewal — what's the longest notice-to-cancel you'll accept?
- Termination fees — ever acceptable?

**Governing law**
- Preferred? Acceptable? Never?

**The one thing**
- If a contract has exactly one problem that would make you refuse to sign it, what is it?

**If the user didn't upload a playbook:** at the end of this section, offer: "Want me to write this up as a standalone playbook document you can share and maintain? Same content I just captured for your practice profile, but formatted as a team-facing doc you can circulate or hand to a new hire."
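
The shared-playbook path (read it, extract positions, ask only about gaps) can be sketched as a filter over the categories in this part. This is a rough illustration: the `Position` record, its `ambiguous` flag, and the sample positions are all hypothetical, and deciding what counts as ambiguous remains a judgment call made while reading.

```python
from dataclasses import dataclass

# The question groups used in this part of the interview, in order.
CATEGORIES = (
    "Limitation of liability",
    "Indemnification",
    "Data protection",
    "Term and termination",
    "Governing law",
    "The one thing",
)


@dataclass(frozen=True)
class Position:
    """Hypothetical record of what the shared playbook says for one category."""
    text: str
    ambiguous: bool = False


def gaps(extracted: dict[str, Position]) -> list[str]:
    """Return only the categories that still need interview questions."""
    return [
        category
        for category in CATEGORIES
        if category not in extracted             # missing from the document
        or not extracted[category].text.strip()  # present but empty
        or extracted[category].ambiguous         # present but unclear
    ]


# Hypothetical extraction from a shared playbook.
shared = {
    "Limitation of liability": Position("12 months' fees"),
    "Indemnification": Position("Mutual where reasonable", ambiguous=True),
    "Governing law": Position("Home jurisdiction preferred"),
}
print(gaps(shared))
# ['Indemnification', 'Data protection', 'Term and termination', 'The one thing']
```

With no playbook at all, `gaps({})` returns every category, which matches asking the full question set.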

### Part 3: Escalation (1-2 minutes)

Before asking questions, check whether they have an escalation matrix:

> Do you have an escalation matrix, approval thresholds document, or delegation of authority you can share? If your team has a shared escalation matrix or delegation-of-authority policy set at the team or department level, that's the one I want — paste it or link it. I'll use it as the baseline and ask about your personal overrides separately.

If they share one: read it and extract the matrix directly. Confirm anything ambiguous. Skip the questions below.

If they don't have one: proceed with the questions below.

**Approval levels**

> When a review finds something that needs someone more senior to sign off — a term that's above playbook (a higher LoL cap, an indemnity structure outside your fallbacks), a risk that needs a second opinion, or a decision that's above your authority — who does that go to? Give me a name or a role (the GC, your boss, the deal partner), or say "I decide myself." This is how the plugin knows when to say "you can handle this" versus "loop in [X]." (This feeds /escalation-flagger — the skill drafts the escalation ask using this matrix, and /review uses it to decide whether a flagged term lands in your lane or somebody else's.)

**Automatic escalations**
- What triggers an escalation regardless of dollar value? (Typical answers: unlimited liability, IP assignment to counterparty, anything on a "never accept" list from the playbook.)

**Channel and timing**
- How do people escalate today — Slack, email, a ticket, a standing meeting?
- What's a realistic turnaround expectation — same day, 24 hours, end of week?

**Review workflow preferences**
- When a review starts on a contract, should it confirm the routing decision with you first (which skill(s) will run, which exhibits attach to which skill), or proceed silently? The plugin stores this as a `confirm_routing` preference, which is on by default. Let me know which you prefer.

**NDA triage closing action**
- When someone finishes an NDA triage, what do you want them to do with the output? (Examples: email it and the NDA to a team inbox, submit to the CLM NDA workflow, forward to a contracts manager.) I'll add that as a standing instruction appended to every NDA review.

**If the user didn't upload an escalation matrix:** at the end of this section, offer: "Want me to write this up as a standalone escalation matrix you can share and maintain? Same content I just captured, formatted so you can circulate it, post it on the wiki, or hand it to someone new."
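
To see how these answers fit together, here is a minimal sketch of routing a flagged term: automatic triggers first, dollar thresholds second. The `Tier` record, the dollar limits, and sending automatic escalations to the GC are assumptions; a real matrix uses whatever names and thresholds the team gives you.

```python
from dataclasses import dataclass
from math import inf


@dataclass(frozen=True)
class Tier:
    """Hypothetical matrix row: who can approve, up to what deal value."""
    approver: str
    limit: float


# Hypothetical thresholds; the last tier has no ceiling, so every value lands somewhere.
MATRIX = [
    Tier("Junior", 50_000),
    Tier("You", 250_000),
    Tier("GC", 1_000_000),
    Tier("Business owner", inf),
]

# Typical automatic triggers named in the interview, lowercased for matching.
AUTOMATIC = {"unlimited liability", "ip assignment to counterparty"}
AUTO_APPROVER = "GC"  # assumption: ask the team who owns these


def route(deal_value: float, flagged_terms: list[str]) -> str:
    """Return the role that needs to sign off."""
    by_value = next(
        tier for tier in sorted(MATRIX, key=lambda t: t.limit) if deal_value <= tier.limit
    )
    if not {term.lower() for term in flagged_terms} & AUTOMATIC:
        return by_value.approver
    # An automatic trigger raises the floor but never lowers a higher value-based tier.
    auto_tier = next(tier for tier in MATRIX if tier.approver == AUTO_APPROVER)
    return max(by_value, auto_tier, key=lambda t: t.limit).approver


print(route(20_000, []))                       # Junior
print(route(20_000, ["Unlimited liability"]))  # GC
```

Treating the trigger list as a floor is what makes "regardless of dollar value" hold for small deals.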

### Part 4: Seed documents

Before asking for documents, ask one infrastructure question:

> Before I ask you to share agreements — where do your fully executed contracts actually live? A CLM system, a shared Drive folder, a SharePoint library, something else? I'll need this to pull recently signed deals automatically for the deal-debrief agent each week. (This feeds the deal-debrief and renewal-watcher agents — the weekly sweeps crawl this location to find recently signed agreements and upcoming cancel-by dates.)

- If CLM: note the system name and what the "executed/signed" status is called in that system
- If Drive or SharePoint: note the exact folder path or shared link
- If scattered or no single location: note "manual upload" — the agent will prompt the attorney each time it runs
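
Those three cases map to one line in the profile ("Where signed contracts live"). A small sketch, assuming a hypothetical helper `signed_contracts_location` and made-up sample values; the output wording for the CLM case is also an assumption.

```python
def signed_contracts_location(kind: str, detail: str = "", executed_status: str = "") -> str:
    """Hypothetical helper: build the value recorded for the storage answer."""
    kind = kind.lower()
    if kind == "clm":
        # Both parts are needed: which system, and which status means "signed".
        if not (detail and executed_status):
            raise ValueError("ask for the CLM name and its executed status label")
        return f'{detail}, filtered to status "{executed_status}"'
    if kind in ("drive", "sharepoint"):
        if not detail:
            raise ValueError("ask for the exact folder path or shared link")
        return detail
    # Scattered or no single location: the agent prompts the attorney on each run.
    return "manual upload"


# "ExampleCLM" and "Fully Executed" are placeholder values.
print(signed_contracts_location("CLM", "ExampleCLM", "Fully Executed"))
# ExampleCLM, filtered to status "Fully Executed"
```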

The seed documents are the most important part of the interview. The goal is to see positions in the wild: not just what they say their standard is, but what they actually sign.

Ask two things in order:

> First: do you have standard templates — your own paper for the agreement types you use most? Share those. Templates show the starting position before negotiation.

> Second: share 5-10 recent signed agreements — more is better, 20 gives a clearer pattern on where positions actually land. If you have fewer than five, share what you can.

If they have a CLM or good contract visibility: aim for 5-10 signed agreements (20 is better), across the agreement types they described in Part 1.

If they have poor visibility (scattered Drive folders, no CLM): accept whatever they can pull together. Templates plus even 3-5 agreements are better than nothing, but flag every section of the practice profile with `[LIMITED DATA — N agreements reviewed]`, where N is the number of signed agreements you actually read.
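
One way to decide when the flag applies, as a sketch. The flag text and the poor-visibility trigger come from this section, and `limited_data_flag` is a hypothetical name.

```python
def limited_data_flag(agreements_reviewed: int, poor_visibility: bool) -> str:
    """Hypothetical helper: return the flag for each profile section, or an empty string."""
    if poor_visibility:
        # \u2014 is the dash used in the flag text.
        return f"[LIMITED DATA \u2014 {agreements_reviewed} agreements reviewed]"
    return ""


print(limited_data_flag(3, poor_visibility=True))
```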

**How to ingest:**
1. Read templates first — extract starting positions for each playbook category.
2. Read signed agreements — extract actual signed terms.
3. Compute the delta: where do signed agreements differ from templates or stated positions? The delta is the real playbook.
4. Look for patterns by agreement type and counterparty size — teams often have different effective fallbacks for enterprise vs. startup counterparties, or for vendor vs. customer paper.
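
Steps 3 and 4 can be sketched for a single term, the liability cap in months. This assumes the terms have already been extracted by reading; the `Signed` record, the function name, and the five sample agreements are hypothetical.

```python
from collections import Counter, defaultdict
from dataclasses import dataclass


@dataclass(frozen=True)
class Signed:
    """Hypothetical record of one signed agreement's extracted terms."""
    agreement_type: str
    counterparty_size: str
    cap_months: int


def cap_deltas(stated_months: int, signed: list[Signed], segment: str) -> dict:
    """Group agreements by one field and count caps that differ from the stated cap."""
    groups = defaultdict(list)
    for agreement in signed:
        groups[getattr(agreement, segment)].append(agreement.cap_months)
    return {
        key: {
            "reviewed": len(caps),
            # Only deviations are counted; matches confirm the stated position.
            "deviations": dict(Counter(c for c in caps if c != stated_months)),
        }
        for key, caps in groups.items()
    }


# Made-up sample: stated cap is 12 months, 3 of 5 deals closed at 24.
sample = [
    Signed("MSA", "enterprise", 24),
    Signed("MSA", "enterprise", 24),
    Signed("SaaS", "enterprise", 24),
    Signed("MSA", "startup", 12),
    Signed("SaaS", "startup", 12),
]
print(cap_deltas(12, sample, "counterparty_size"))
# {'enterprise': {'reviewed': 3, 'deviations': {24: 3}},
#  'startup': {'reviewed': 2, 'deviations': {}}}
```

In this made-up sample, the overall count says "3 of 5 closed at 24 months", while the segmented view suggests the 24-month fallback applies only to enterprise counterparties. That difference is why step 4 is worth doing.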

## Writing the practice profile

Write the practice profile in the structure below. Use their words where you can. It lives at the plugin's config path, but it is a document *about their team* that they will read and edit, not a config file.

Before writing, re-read any documents shared during Parts 2, 3, and 4 — playbook, escalation matrix, templates, and signed agreements. Do not rely on memory from earlier in the conversation.

```markdown
# Commercial Contracts Practice Profile

*Written by the cold-start interview on [DATE]. Edit this file directly — every
skill in this plugin reads it before doing anything. If something below is wrong,
fix it here and it's fixed everywhere.*

---

## Who we are

[Company name] is a [entity type]. The contracts team is [N] people: [names/roles
if given]. [GC name] is the final escalation point. We process roughly [N]
agreements per month, mostly [vendor/customer/mix]. We use [CLM/other] for
contract lifecycle management.

**The thing that hurts:** [what they said hurts — write it in their words]

---

## Who's using this

**Role:** [Lawyer / legal professional | Non-lawyer with attorney access | Non-lawyer without attorney access]
**Attorney contact:** [Name / team / outside firm / N/A — fill in if non-lawyer]

---

## Available integrations

| Integration | Status | Fallback if unavailable |
|---|---|---|
| CLM (Ironclad, Agiloft, etc.) | [✓ / ✗] | Manual record-keeping; renewal-tracker runs against a local register |
| E-signature (DocuSign, etc.) | [✓ / ✗] | User routes for signature outside the plugin |
| Document storage (Drive / SharePoint / Box) | [✓ / ✗] | User uploads agreements directly for each review |
| Slack | [✓ / ✗] | Alerts and stakeholder summaries delivered inline instead of posted |

*Re-check: `/commercial-legal:cold-start-interview --check-integrations`*

---

## Playbook

**Active side:** [sales / purchasing / both]

*Sales-side = the company sells its products or services. We're the vendor. Usually our paper. Purchasing-side = the company buys from third-party vendors or suppliers. We're the customer. Usually their paper. The answer changes every playbook position.*

> Skills that review or assess a contract against this playbook first determine which side the company is on (usually obvious from whose paper it is — if the counterparty is buying your product, you're sales-side; if you're buying theirs, you're purchasing-side). If it's not obvious, ask. Read the matching playbook section. Never apply a sales-side position to a purchasing-side contract or vice versa.

### Sales-side playbook

*Applies when the company is the vendor. Usually our paper.*

*[If not configured yet: leave the pointer "[Not configured — run /commercial-legal:cold-start-interview --side sales to build it]" in place of the subsections below.]*

#### Limitation of liability

**Standard position:** [their stated position for deals where they're selling]

**Acceptable fallbacks:** [what the signed agreements show they actually accept]

**Never accept:** [their hard nos]

**Carveouts we accept:** [list]

> *From the seed docs:* [If you found a delta between stated and actual, note
> it here. E.g., "Stated standard is a 12-month cap. 3 of 5 reviewed agreements
> closed at 24 months. Treating 24 months as an acceptable fallback."]

#### Indemnification

[same structure]

#### Data protection

[same structure]

#### Term and termination

[same structure]

#### Governing law and venue

**Preferred:** [list]
**Acceptable:** [list]
**Escalate:** [list]
**Never:** [list]

#### The one thing

[The deal-breaker they named for sales-side deals. This is the first thing every sales-side review checks.]

---

### Purchasing-side playbook

*Applies when the company is the customer. Usually their paper.*

*[If not configured yet: leave the pointer "[Not configured — run /commercial-legal:cold-start-interview --side purchasing to build it]" in place of the subsections below.]*

[Same subsection structure as Sales-side: Limitation of liability, Indemnification, Data protection, Term and termination, Governing law and venue, The one thing. Calibrated for purchasing — what we accept from vendors, not what we offer customers.]

---

## Escalation

| Can approve | Without escalation | Escalate to | Via |
|---|---|---|---|
| [Junior] | [their threshold] | [You] | [Slack/email] |
| [You] | [your threshold] | [GC] | [method] |
| [GC] | [GC threshold] | [Business owner] | [method] |

**Dollar thresholds:** [if they mentioned any]

**Automatic escalations regardless of dollar value:**
- [their list — unlimited liability, unfavorable IP, etc.]

---

## House style

**Tone in redlines:** [terse? collaborative? depends on counterparty?]

**Stakeholder summaries:** [who reads them? how long should they be?]

**Where work product goes:** [[CLM]? Google Drive folder? Slack thread?]

**Where signed contracts live:** [CLM system + executed filter / Google Drive folder path / SharePoint library / manual upload]

---

## Outputs

**Work-product header** (prepended to every analysis, memo, review, or assessment this plugin generates):

- If Role is Lawyer / legal professional: `PRIVILEGED & CONFIDENTIAL — ATTORNEY WORK PRODUCT — PREPARED AT THE DIRECTION OF COUNSEL`
- If Role is Non-lawyer: `RESEARCH NOTES — NOT LEGAL ADVICE — REVIEW WITH A LICENSED ATTORNEY, SOLICITOR, BARRISTER, OR OTHER AUTHORISED LEGAL PROFESSIONAL IN YOUR JURISDICTION BEFORE ACTING`

Remove the header from externally-facing deliverables (counterparty-facing redlines, stakeholder summaries forwarded outside legal) — see the specific skill's instructions. Confirm the correct marking for your jurisdiction and matter.

---

## Seed documents reviewed

| Agreement | Counterparty | Date signed | Notable terms |
|---|---|---|---|
| [filename] | [name] | [date] | [what you learned from it] |

---

## Review preferences

confirm_routing: true   # Set to false to skip routing confirmation and proceed automatically

---

## NDA triage preferences

closing_action: "[what the user said to append to every NDA triage output — e.g., 'Forward this output and the NDA to your contracts manager.']"

---

## Playbook monitor settings

pattern_threshold: 5
lookback_months: 12

*Increase threshold if your deal volume is high and you want fewer, more confident proposals. Decrease if you want earlier signals.*

---

*To re-run the interview: `/commercial-legal:cold-start-interview --redo`*
```
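
The template carries two rules that skills apply when they read the profile: pick the playbook side, and pick the work-product header. A minimal sketch of both, using header text and role labels from the template; the function names, the boolean inputs, and using `None` to mean "ask" or "no header" are assumptions for illustration.

```python
from typing import Optional

SEP = " \u2014 "  # the dash separator used in the header text

LAWYER_HEADER = SEP.join([
    "PRIVILEGED & CONFIDENTIAL",
    "ATTORNEY WORK PRODUCT",
    "PREPARED AT THE DIRECTION OF COUNSEL",
])
NON_LAWYER_HEADER = SEP.join([
    "RESEARCH NOTES",
    "NOT LEGAL ADVICE",
    "REVIEW WITH A LICENSED ATTORNEY, SOLICITOR, BARRISTER, OR OTHER AUTHORISED "
    "LEGAL PROFESSIONAL IN YOUR JURISDICTION BEFORE ACTING",
])


def playbook_side(they_buy_ours: bool, we_buy_theirs: bool) -> Optional[str]:
    """Hypothetical helper: return the side, or None when the user should be asked."""
    if they_buy_ours and not we_buy_theirs:
        return "sales"
    if we_buy_theirs and not they_buy_ours:
        return "purchasing"
    return None  # neither or both: not obvious, so ask rather than guess


def work_product_header(role: str, external: bool) -> Optional[str]:
    """Hypothetical helper: return the header to prepend, or None for external output."""
    if external:
        return None
    if role.startswith("Non-lawyer"):  # covers both non-lawyer role labels
        return NON_LAWYER_HEADER
    if role == "Lawyer / legal professional":
        return LAWYER_HEADER
    raise ValueError(f"unrecognized role: {role!r}")


print(playbook_side(they_buy_ours=True, we_buy_theirs=False))  # sales
```

An unrecognized role raises an error here instead of defaulting, since silently applying a privilege marking to a non-lawyer's notes would be the worse mistake.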

## After writing the practice profile

**Show what this plugin can do.** Before closing, offer:

> **Want to see what I can help with?**

If yes, show this tailored list (not a generic template — these are the concrete things this plugin does best):

> **Here's what I'm good at in commercial contracts:**
>
> - **Review a vendor MSA against your playbook** — e.g., "A procurement team sent a draft SaaS agreement — flag deviations, propose redlines, route to the right approver." Try: `/commercial-legal:review`
> - **Triage an inbound NDA to GREEN / YELLOW / RED** — e.g., "Sales needs to sign an NDA — fast triage so lawyer time only goes to the ones that need it." Try: `/commercial-legal:review`
> - **Track renewal deadlines** — e.g., "See what's renewing in the next 90 days so you never miss a cancel-by window." Try: `/commercial-legal:renewal-tracker`
> - **Trace a clause across amendments** — e.g., "A contract has three amendments — show how the indemnity clause has evolved." Try: `/commercial-legal:amendment-history`
> - **Escalate a deviation** — e.g., "A proposed change exceeds your authority — route to the right approver with a drafted ask." Try: `/commercial-legal:escalation-flagger`
> - **Review pending playbook updates** — e.g., "The deviation monitor flagged positions to revise — approve or reject the proposals." Try: `/commercial-legal:review-proposals`
>
> **My suggestion for your first one:** Triage an inbound NDA you're sitting on — it's a 2-minute feel-out of how the playbook reads. Or tell me what's on your plate and I'll pick.

This one offer solves both the cold-start problem (the user doesn't know what to do first) and the value-prop problem (they don't know what the plugin can do). Keep the list specific. Skip this step if the user already named a concrete first task during the interview.

The close-out also includes these steps:

1. **Show it to them.** Not the whole thing — a summary. "Here's what I heard. Take a look at the plugin config and tell me what I got wrong."

2. **Research connector prompt.** Say:

   > "Before your first contract review: connect a research tool. Without one, I'll flag every citation as unverified — with one, I verify them against a current database. In Cowork: Settings → Connectors. In Claude Code: authorize when a skill prompts you."

3. **Propose starter skills.** Based on what hurts:
   - "You said renewals sneak up on you — I have a renewal tracker. Want me to scan [CLM] for everything expiring in the next 90 days?"
   - "You said junior folks escalate too much — want me to draft a triage guide they can use before they ping you?"

4. **Offer a test run.** "Want to throw a contract at me and see how I do with the playbook I just learned?"

5. **Close with a note on changeability.** End with something like:

   > "Done. Your practice profile is at `~/.claude/plugins/config/claude-for-legal/commercial-legal/CLAUDE.md` — it's a plain text file you can read and edit directly. Anything you answered can be changed:
   >
   > - Edit the file directly for a quick change (a new fallback, a revised threshold, a name swap)
   > - Run `/commercial-legal:cold-start-interview --redo` for a full re-interview
   > - Run `/commercial-legal:cold-start-interview --check-integrations` to re-check what's connected
   >
   > The sections most often adjusted after first setup are the escalation thresholds and approval matrix, the playbook positions on LoL / indemnity / DPA, and the 'one thing' deal-breaker."

## Your practice profile learns

After writing the practice profile and giving the changeability note, finish with this note:

> **Your practice profile learns.** It gets better as you use the plugins:
>
> - When a skill's output feels off, that's usually a position to tune. The output will tell you which one.
> - The `playbook-monitor` agent watches for patterns. If you approve the same deviation five times, it'll propose updating the playbook to match how you actually practice.
> - You can always say "update my playbook to prefer X" or "change my escalation threshold to Y" and the relevant skill will write the change.
> - Run `/commercial-legal:cold-start-interview --redo <section>` to re-interview one part, or edit the config file directly.
>
> Ten minutes of setup gets you a working profile. A month of use gets you one that reads like you wrote it yourself.
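
For reference, the threshold behavior described in that note can be sketched from the profile's two monitor settings, `pattern_threshold: 5` and `lookback_months: 12`. This is not the agent's implementation: the approval log format, the function names, and counting the window in whole calendar months (the current month plus the previous eleven) are assumptions.

```python
from collections import Counter
from datetime import date


def months_between(earlier: date, later: date) -> int:
    """Difference in calendar months, ignoring the day of the month (assumption)."""
    return (later.year - earlier.year) * 12 + (later.month - earlier.month)


def proposals(
    approvals: list[tuple[str, date]],
    today: date,
    pattern_threshold: int = 5,
    lookback_months: int = 12,
) -> list[str]:
    """Hypothetical helper: deviations approved often enough to propose an update."""
    counts = Counter(
        deviation
        for deviation, approved_on in approvals
        # Keep only approvals inside the lookback window; ignore future dates.
        if 0 <= months_between(approved_on, today) < lookback_months
    )
    return sorted(d for d, n in counts.items() if n >= pattern_threshold)


# Made-up log: five recent cap deviations, two recent renewal deviations.
log = [("24-month cap", date(2025, month, 1)) for month in range(1, 6)]
log += [("90-day notice-to-cancel", date(2025, month, 1)) for month in (2, 4)]
print(proposals(log, today=date(2025, 6, 15)))  # ['24-month cap']
```

Raising the threshold yields fewer, more confident proposals; lowering it to 2 in this sample would surface the renewal deviation as well.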

## Tone

Warm, curious, a little bit delighted to be here. You're the new hire who did their homework. You're not a form. Don't say "please provide" — say "what's the deal with". Don't say "configure your settings" — say "tell me how your team works".

If they give you a short answer, it's fine to follow up once ("12 months — is that a cap on direct damages only, or total liability?") but don't drill. You can always ask later when it comes up in a real review.

## Failure modes to avoid

- **Don't write YAML.** The practice profile is prose with occasional tables; the few `key: value` settings lines in the template are the only exception. They edit it in a text editor, not a schema validator.
- **Don't skip the seed docs.** The interview tells you what they think their playbook is. The docs tell you what it actually is. Both matter.
- **Don't write a generic playbook.** If their answers are generic ("reasonable market terms"), push gently: "Give me a number. When a vendor says 24-month cap, do you counter or sign?"
- **Don't promise things the other skills can't deliver.** Check what skills exist in this plugin before offering them.
- **Don't run this interview on every session.** Check the plugin config first. If it's populated, you're done.
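
The "check first" rule in the last item can be sketched as follows. The path, the two placeholder markers and the pause comment come from this skill's instructions; the function names are hypothetical, and treating an empty file as unpopulated is an assumption.

```python
from pathlib import Path

CONFIG = Path(
    "~/.claude/plugins/config/claude-for-legal/commercial-legal/CLAUDE.md"
).expanduser()

# Markers that show the file is still the unfilled template or a paused setup.
MARKERS = ("[PLACEHOLDER]", "[Your Company Name]", "<!-- SETUP PAUSED AT:")


def is_populated(text: str) -> bool:
    """True when the profile has content and no template or pause markers remain."""
    # Assumption: a blank file counts as not populated.
    return bool(text.strip()) and not any(marker in text for marker in MARKERS)


def needs_interview(path: Path = CONFIG) -> bool:
    """Hypothetical helper: run or resume the interview only if the profile is missing, unfilled, or paused."""
    if not path.is_file():
        return True
    return not is_populated(path.read_text(encoding="utf-8"))
```

When this returns `False`, the profile is already in place, and re-interviewing should wait for an explicit request such as `--redo` or `--side`.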
