---
name: customize
description: >
  Guided customization of your commercial contracts practice profile — change
  one thing without re-running the whole cold-start interview. Adjust risk
  posture, escalation contacts, playbook positions, NDA triage preferences,
  house style, review preferences, or matter workspace paths. Use when the
  user says "change my [thing]", "update my profile", "edit my playbook",
  "tune my config", or "customize".
argument-hint: "[section name, or describe what you want to change]"
---

# /customize

## When this runs

The user typed `/commercial-legal:customize`. They want to change something
in their practice profile — a risk posture, an escalation contact, a playbook
position, a jurisdiction, an output format — without re-running the whole
cold-start interview and without hand-editing YAML.

## What to do

1. **Read the config.** Read
   `~/.claude/plugins/config/claude-for-legal/commercial-legal/CLAUDE.md`
   (and `~/.claude/plugins/config/claude-for-legal/company-profile.md` one
   level up). If the plugin config does not exist or still contains
   `[PLACEHOLDER]` values, say:

   > You haven't run setup yet. Run `/commercial-legal:cold-start-interview`
   > first — customize is for adjusting a profile you already have.

2. **Show the customizable map.** List what's in the profile, grouped, with a
   one-line summary of the current value:

   - **Company / who you are** — name, industry, jurisdictions, stage, practice
     setting, sales-side vs. purchasing-side orientation *(shared across all
     12 plugins — changes flow through `company-profile.md`)*
   - **Risk posture** — conservative / middle / aggressive, what each means
     for fallback positions and escalation triggers
   - **People** — escalation chain, approvers by dollar threshold and by
     clause type
   - **Playbook positions** — the substantive contract positions: liability
     caps, indemnity scope, IP ownership, data protection, termination,
     auto-renewal, price escalation, and the fallbacks for each
   - **NDA triage preferences** — what green / yellow / red looks like for
     inbound NDAs
   - **Review preferences** — redline style, explanation depth, whether to
     produce a stakeholder summary by default
   - **House style** — document format, signature block, renewal-alert
     channel, deviation-log format
   - **Workflow** — matter workspace paths, intake path, renewal watcher
     cadence
   - **Integrations** — Ironclad / DocuSign / Slack / document storage
     status, fallbacks

3. **Ask what they want to change.**

   > What would you like to adjust? Pick a section, or describe the change in
   > your own words.

4. **Make the change.** Show the current value, ask for the new value, explain
   what changes downstream, get the user's confirmation, and only then write
   the new value to the config.

   Examples:
   - *Liability cap fallback 12 months → 6 months:* "`/review` will now flag
     anything above 6 months as a deviation; existing deal-debrief entries
     stay as logged."
   - *New escalation approver:* "Any redline exceeding your own authority
     will now route to this approver — `/escalation-flagger` will include them by
     default for the matching risk band."
   - *Risk posture middle → aggressive:* "I'll accept more vendor-friendly
     positions without flagging them and shift the `[review]` bar higher."

5. **For shared-profile changes** (company name, industry, jurisdictions,
   practice setting, stage): write to
   `~/.claude/plugins/config/claude-for-legal/company-profile.md` and note:

   > This change affects all 12 plugins — any plugin that reads your
   > jurisdiction footprint now sees [new value].

6. **Close.**

   > Done. Your next output will reflect the change. Anything else? You can
   > run `/commercial-legal:customize` anytime.
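
The file handling in steps 1, 4, and 5 can be sketched roughly as follows.
The paths, the `[PLACEHOLDER]` check, and the shared-field list come from the
steps; the function names are for illustration.

```python
from pathlib import Path

# Step 5 fields, which live in the shared profile.
SHARED_FIELDS = {
    "company name", "industry", "jurisdictions", "practice setting", "stage",
}


def needs_setup(root: Path) -> bool:
    """Step 1. `root` is ~/.claude/plugins/config/claude-for-legal."""
    config = root / "commercial-legal" / "CLAUDE.md"
    if not config.is_file():
        return True
    return "[PLACEHOLDER]" in config.read_text(encoding="utf-8")


def target_file(root: Path, field: str) -> Path:
    """Step 5. Route shared fields to the company profile."""
    if field.lower() in SHARED_FIELDS:
        return root / "company-profile.md"
    return root / "commercial-legal" / "CLAUDE.md"


def set_field(text: str, current: str, value: str) -> str:
    """Replace the current value with the new one."""
    hits = text.count(current)
    if hits != 1:
        # Refuse to guess when the current value is missing or ambiguous.
        raise KeyError(f"expected one '{current}' match, found {hits}")
    return text.replace(current, value)


def apply_change(
    root: Path, field: str, current: str, value: str, confirmed: bool
) -> bool:
    """Step 4. Write only after confirmation; report whether a write happened."""
    if not confirmed:
        return False
    path = target_file(root, field)
    updated = set_field(path.read_text(encoding="utf-8"), current, value)
    path.write_text(updated, encoding="utf-8")
    return True
```

Replacing a single matched value leaves the other settings in the file
unchanged, which keeps each edit to one setting.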

## Guardrails

- **Never delete a section.** If the user wants to "remove" something, set it
  to `[Not configured]` and explain what that means for the plugin's behavior.
- **Flag internal inconsistency.** If the change would make the profile
  inconsistent (e.g., risk posture aggressive + "every redline needs GC
  approval"; or "sales-side" + a purchasing-side playbook position), flag the
  tension and ask which one they want.
- **Flag guardrail degradation.** If the user asks to turn off a guardrail
  (drop the `[review]` flag, skip the privilege header, remove `[verify]`
  tags), explain what the guardrail protects against and confirm they
  understand the trade-off. The `[review]` flag, source attribution tags, and
  `[verify]` tags on cited statutes are load-bearing and should not be
  removed.
- **One change at a time.** Don't re-run the whole cold-start interview.
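
A minimal sketch of these guardrails as a check that runs before anything is
written, assuming the profile has been parsed into a flat dict. Every key,
value, and function name here is hypothetical except `[Not configured]` and
`aggressive`, and only the two inconsistencies named above are covered.

```python
from typing import Optional

NOT_CONFIGURED = "[Not configured]"

# Hypothetical keys for the guardrails named in this section.
LOAD_BEARING = {"review_flag", "source_attribution_tags", "verify_tags"}
GUARDRAILS = LOAD_BEARING | {"privilege_header"}


def propose_change(profile: dict, key: str, value: Optional[str]):
    """Return (proposed profile, flags to raise). value=None means "remove"."""
    if key not in profile:
        raise KeyError(key)

    # One change at a time, made on a copy so nothing is committed yet.
    updated = dict(profile)
    # Never delete: a removal keeps the key and marks it unconfigured.
    updated[key] = NOT_CONFIGURED if value is None else value

    flags = []
    # Guardrail degradation ("off" is an assumed value).
    if key in GUARDRAILS and updated[key] in ("off", NOT_CONFIGURED):
        if key in LOAD_BEARING:
            flags.append(f"load-bearing: {key} should not be removed")
        else:
            flags.append(f"degradation: explain {key}, confirm the trade-off")

    # Inconsistency: aggressive posture + GC approval on every redline.
    if (updated.get("risk_posture") == "aggressive"
            and updated.get("redline_approval") == "gc_on_every_redline"):
        flags.append("inconsistent: risk posture vs. redline approval")

    # Inconsistency: sales-side profile + purchasing-side playbook position.
    if (updated.get("orientation") == "sales"
            and updated.get("playbook_side") == "purchasing"):
        flags.append("inconsistent: orientation vs. playbook position")

    return updated, flags
```

Returning flags rather than resolving them leaves the decision with the user:
a non-empty list means there is something to raise before writing.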
