---
name: escalation-flagger
description: >
  Route a contract issue to the right approver per the escalation matrix in
  `~/.claude/plugins/config/claude-for-legal/commercial-legal/CLAUDE.md`, and draft the ask. Use when the user
  says "who needs to approve this", "escalate this", "does this need GC sign-off",
  "route this for approval", or when another skill finds an issue that exceeds the
  reviewer's authority.
argument-hint: "[describe the issue, or reference a review memo]"
---

# /escalation-flagger

Names the approver for a contract issue per the `~/.claude/plugins/config/claude-for-legal/commercial-legal/CLAUDE.md` escalation matrix and drafts the message so you're not writing "hey got a sec" at 5pm.

## Instructions

1. **Load `~/.claude/plugins/config/claude-for-legal/commercial-legal/CLAUDE.md`** → Escalation section. If the section is missing, say so: the practice profile needs editing.

2. **Characterize the issue:** dollar threshold / term deviation / automatic trigger / business decision.

3. **Match to matrix, name the approver.** Be specific — a person or role, not "legal leadership."

4. **Draft the ask** per the template below: what the contract says, what the playbook says, options with a recommendation, and a decision-by date.

5. **Do not send.** Draft it, show it, let the lawyer send.

## Examples

```
/commercial-legal:escalation-flagger
The Acme MSA has uncapped liability — who approves and what do I say?
```

```
/commercial-legal:escalation-flagger
Reference: acme-review-memo.md
Issue: §8.2 indemnity carveouts
```

---

## Matter context

Check `## Matter workspaces` in the practice-level CLAUDE.md. If `Enabled` is `✗` (the default for in-house users), skip the rest of this paragraph: skills use practice-level context and the matter machinery is invisible. If workspaces are enabled and there is no active matter, ask: "Which matter is this for? Run `/commercial-legal:matter-workspace switch <slug>` or say `practice-level`." Load the active matter's `matter.md` for matter-specific context and overrides. Write outputs to the matter folder at `~/.claude/plugins/config/claude-for-legal/commercial-legal/matters/<matter-slug>/`. Never read another matter's files unless `Cross-matter context` is `on`.
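
The matter rules come down to two checks: where outputs go and which files may be read. A minimal sketch, assuming the workspace settings have already been read from CLAUDE.md; `matter_output_dir`, `may_read`, and their parameters are hypothetical names, not part of the plugin.

```python
from pathlib import Path
from typing import Optional

BASE = Path("~/.claude/plugins/config/claude-for-legal/commercial-legal")


def matter_output_dir(enabled: bool, active_matter: Optional[str]) -> Optional[Path]:
    """Hypothetical helper: matter folder for outputs, or None for practice-level."""
    if not enabled or active_matter == "practice-level":
        return None  # matter machinery stays out of the way
    if active_matter is None:
        # Enabled with no active matter: stop and ask rather than pick one.
        raise LookupError("Which matter is this for?")
    return BASE / "matters" / active_matter


def may_read(target_matter: str, active_matter: str, cross_matter_context: str) -> bool:
    """Hypothetical helper: other matters are off limits unless the setting is 'on'."""
    return target_matter == active_matter or cross_matter_context == "on"
```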

---

## Purpose

Every contracts team has an escalation matrix, written or not. This skill reads the written one (in `~/.claude/plugins/config/claude-for-legal/commercial-legal/CLAUDE.md`), matches a contract issue against it, names the approver, and drafts the ask so the lawyer isn't writing "hey do you have a sec" messages at 5pm.

## Load the matrix

**Which side?** Before matching to the matrix, determine which side of the contract the company is on. This is usually obvious: if the counterparty is a vendor or supplier providing goods or services, you're purchasing-side; if the counterparty is a customer buying your product or service, you're sales-side. If it's not obvious, ask.

Read the matching playbook section (`### Sales-side playbook` or `### Purchasing-side playbook`) to evaluate whether the term is inside the fallbacks or triggers an automatic escalation, because a term that's fine on one side can be a hard no on the other. Note the side in the drafted ask so the approver knows which playbook was applied.
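
The side check is a lookup with an explicit "ask" outcome. A rough sketch, assuming the counterparty's role has been reduced to a single word; `playbook_for` and the role labels are hypothetical.

```python
from typing import Optional

# Assumed role labels, mapped to the playbook heading that applies to the company.
PLAYBOOK_BY_COUNTERPARTY_ROLE = {
    "vendor": "### Purchasing-side playbook",
    "supplier": "### Purchasing-side playbook",
    "customer": "### Sales-side playbook",
}


def playbook_for(counterparty_role: str) -> Optional[str]:
    """Hypothetical helper: heading to read, or None when the user must be asked."""
    return PLAYBOOK_BY_COUNTERPARTY_ROLE.get(counterparty_role.strip().lower())
```

There is deliberately no default side: an unrecognized role such as "partner" returns `None`, which means ask.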

Read `~/.claude/plugins/config/claude-for-legal/commercial-legal/CLAUDE.md` → `## Escalation`. If the section is missing or vague, say so. The cold-start interview should have captured it; if it didn't, the practice profile needs editing.

Expected structure of the `## Escalation` section:

| Can approve | Threshold | Escalates to | Via |
|---|---|---|---|
| Paralegal | Standard terms, <$50K | Counsel | Slack |
| Counsel | Non-standard but within fallbacks, <$500K | GC | Slack or email |
| GC | Everything else | CFO/Board | Meeting |

Plus **automatic escalation triggers** — things that escalate regardless of dollar value. Typically: unlimited liability, IP assignment, anything on the "never accept" lists.
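
Loading the matrix means isolating the `## Escalation` section and reading its table. A minimal sketch, assuming the section holds one pipe table with no escaped pipes; `read_section`, `parse_matrix`, and the sample profile are hypothetical.

```python
import re
from typing import Optional


def read_section(markdown: str, heading: str = "## Escalation") -> Optional[str]:
    """Hypothetical helper: text under `heading`, or None if it is missing."""
    lines = markdown.splitlines()
    stripped = [line.strip() for line in lines]
    if heading not in stripped:
        return None  # caller reports that the practice profile needs editing
    body = []
    for line in lines[stripped.index(heading) + 1:]:
        if re.match(r"#{1,2} ", line):  # next heading at the same or higher level
            break
        body.append(line)
    return "\n".join(body)


def parse_matrix(section: str) -> list[dict[str, str]]:
    """Hypothetical helper: one dict per table row, keyed by column header."""
    rows = [
        [cell.strip() for cell in line.strip().strip("|").split("|")]
        for line in section.splitlines()
        if line.strip().startswith("|")
    ]
    if len(rows) < 3:  # need a header, a separator, and at least one data row
        return []
    header, _separator, *data = rows
    return [dict(zip(header, row)) for row in data]


# Assumed sample profile, using the first row of the expected structure.
profile = """## Escalation
| Can approve | Threshold | Escalates to | Via |
|---|---|---|---|
| Paralegal | Standard terms, <$50K | Counsel | Slack |
## Matter workspaces
"""
matrix = parse_matrix(read_section(profile))
```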

## Workflow

### Step 1: Characterize the issue

What's being escalated?

- **Dollar threshold:** Contract value exceeds someone's approval authority
- **Term deviation:** A term is outside the playbook fallbacks — someone more senior needs to decide whether to accept
- **Automatic trigger:** One of the always-escalate items is present
- **Business decision:** Not a legal call — needs the business owner, not legal leadership

Don't escalate things that are actually fine. If the term is clearly within the fallbacks in `~/.claude/plugins/config/claude-for-legal/commercial-legal/CLAUDE.md`, the contract is within the reviewer's authority, and no automatic trigger is present, it doesn't need to go up.
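
The four categories can overlap: one contract may be over threshold and also carry an automatic trigger. A small sketch, assuming the legal judgments (is the term within fallbacks, is this a business call) have already been made; `Issue`, its fields, and `characterize` are hypothetical.

```python
from dataclasses import dataclass, field

# Assumed list; the real one comes from the practice profile.
ALWAYS_ESCALATE = {"unlimited liability", "IP assignment"}


@dataclass
class Issue:
    """Hypothetical summary of a contract issue."""
    value_usd: int
    within_fallbacks: bool
    terms: set[str] = field(default_factory=set)
    business_call: bool = False


def characterize(issue: Issue, reviewer_cap_usd: int) -> list[str]:
    """Return every category that applies; an empty list means no escalation."""
    labels = []
    # Matrix caps are written as "<$50K", so a value equal to the cap is over it.
    if issue.value_usd >= reviewer_cap_usd:
        labels.append("dollar threshold")
    if not issue.within_fallbacks:
        labels.append("term deviation")
    if issue.terms & ALWAYS_ESCALATE:
        labels.append("automatic trigger")
    if issue.business_call:
        labels.append("business decision")
    return labels
```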

### Step 2: Match to the matrix

```
Is the issue an automatic trigger?
  → YES: escalate to [person named for that trigger]
  → NO: continue

Is the contract value above the reviewer's threshold?
  → YES: escalate to whoever has authority at that dollar level
  → NO: continue

Is the term deviation outside all documented fallbacks?
  → YES: escalate to whoever can approve non-standard terms
  → NO: reviewer can approve, no escalation needed
  → UNSURE: escalate and note the uncertainty (see Calibration)
```
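
Applied to the sample Paralegal / Counsel / GC matrix, the tree might look like this sketch. It asks the three questions in the tree's order and stops at the first YES. `route`, the term label, and the trigger owners are hypothetical.

```python
import math
from typing import Optional

ROLES = ["Paralegal", "Counsel", "GC"]   # least to most senior
CAPS_USD = [50_000, 500_000, math.inf]   # exclusive upper bound for each role
# Placeholder owners; the real names come from the practice profile.
TRIGGER_OWNERS = {"unlimited liability": "GC", "IP assignment": "GC"}


def route(reviewer: str, value_usd: int, term: str,
          trigger: Optional[str] = None) -> Optional[str]:
    """Hypothetical helper: the approver, or None if the reviewer can approve."""
    if trigger is not None:
        # Ignores dollar value; a KeyError means the matrix names no owner.
        return TRIGGER_OWNERS[trigger]
    dollar_rank = next(i for i, cap in enumerate(CAPS_USD) if value_usd < cap)
    if dollar_rank > ROLES.index(reviewer):
        return ROLES[dollar_rank]
    if term == "outside fallbacks" and reviewer != "GC":
        return "GC"  # "Everything else" in the sample matrix
    return None
```

A $100K contract with an outside-fallback term reviewed by Counsel goes to GC, because Counsel in the sample matrix can approve that value but not that term.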

### Step 3: Name the approver

Be specific. Don't write "escalate to legal leadership"; name the person or role from `~/.claude/plugins/config/claude-for-legal/commercial-legal/CLAUDE.md`. If the matrix doesn't name anyone for this situation, say so: "The escalation matrix doesn't cover [situation]. Suggest asking [GC name] who owns this."
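
A gap in the matrix should be reported, not filled with a guess. A minimal sketch, assuming the matrix has been reduced to a situation-to-approver mapping; `name_approver` and its parameters are hypothetical.

```python
def name_approver(situation: str, approvers: dict[str, str], gc_name: str) -> str:
    """Hypothetical helper: name the approver, or surface the matrix gap."""
    approver = approvers.get(situation)
    if approver:
        return f"Escalate to {approver}."
    # No silent fallback to a generic group such as "legal leadership".
    return (
        f"The escalation matrix doesn't cover {situation}. "
        f"Suggest asking {gc_name} who owns this."
    )
```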

### Step 4: Draft the ask

The approver should be able to decide from the message alone — no "let me pull up the contract."

```markdown
**Escalating to:** [name]
**Via:** [Slack #channel / email / meeting — per `~/.claude/plugins/config/claude-for-legal/commercial-legal/CLAUDE.md`]
**Urgency:** [deadline if there is one]

---

Hey [name] —

Need your call on the [Counterparty] [agreement type]. [One sentence on deal context.]

**The issue:** [Plain English, one paragraph. What they want, why it's outside
our standard, what the risk actually is.]

**What the contract says:**
> "[exact quote]"

**What our playbook says:** [quote from `~/.claude/plugins/config/claude-for-legal/commercial-legal/CLAUDE.md`]

**Options:**
1. **Accept** — [one line on why this might be okay]
2. **Push back with:** "[proposed counter-language]" — [one line on likely counterparty reaction]
3. **Walk** — [one line on whether that's realistic given the business context]

**My recommendation:** [which option and why, briefly]

**Need a decision by:** [date, if there is a deadline]

[Link to full review memo]
```
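
A draft stands alone only if its sections are present and its placeholders are filled. One possible pre-send check, assuming the draft keeps the template's bold labels; `check_draft` and the choice of required labels are hypothetical.

```python
import re

# Assumed minimum set; deadline fields are left out because they are conditional.
REQUIRED_LABELS = [
    "**Escalating to:**",
    "**Via:**",
    "**The issue:**",
    "**What the contract says:**",
    "**What our playbook says:**",
    "**Options:**",
    "**My recommendation:**",
]
# Bracketed text not followed by "(", so markdown links are not flagged.
PLACEHOLDER = re.compile(r"\[[^\]]+\](?!\()")


def check_draft(draft: str) -> list[str]:
    """Hypothetical helper: list missing sections and unfilled placeholders."""
    problems = [f"missing {label}" for label in REQUIRED_LABELS if label not in draft]
    problems += [f"unfilled {match}" for match in PLACEHOLDER.findall(draft)]
    return problems
```

Quoted contract language can contain brackets of its own, so treat "unfilled" hits as prompts to look, not as errors.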

### Step 5: Record the escalation

If this team uses a ticket system or [CLM] approval workflows, log the escalation there. If not, once the lawyer has sent the message, note in the review memo that it was sent, to whom, and when. The next person who reads the memo should see the status.
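
For the review-memo route, a single status line is enough. A sketch, assuming the memo is plain markdown text; `add_status` and the wording of the line are hypothetical.

```python
from datetime import date
from typing import Optional


def add_status(memo: str, issue: str, approver: str,
               sent_on: Optional[date] = None) -> str:
    """Hypothetical helper: return the memo with an escalation status line added."""
    if sent_on is None:
        # The skill only drafts, so "sent" is not recorded without a date.
        status = f"drafted for {approver}, not yet sent"
    else:
        status = f"sent to {approver} on {sent_on.isoformat()}"
    return f"{memo.rstrip()}\n\n**Escalation:** {issue}: {status}\n"
```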

## Calibration: when in doubt, escalate with a note

The cost of an unnecessary escalation is ~30 seconds of the approver's time — they read, say "fine, proceed," and the record shows they saw it. The cost of a missed escalation is signing an unapproved term, which is a one-way door. The costs are not symmetric. **When in doubt, escalate.**
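
The asymmetry can be written as a rough expected-cost comparison. The symbols are assumptions introduced for illustration: $p$ is the probability that the term really needed approval, $C_{\text{esc}}$ is the cost of escalating, and $C_{\text{miss}}$ is the cost of signing an unapproved term. Escalating is the cheaper choice when

$$
p \cdot C_{\text{miss}} > C_{\text{esc}} \quad\Longleftrightarrow\quad p > \frac{C_{\text{esc}}}{C_{\text{miss}}}
$$

When $C_{\text{miss}}$ is far larger than $C_{\text{esc}}$, the right-hand side is close to zero, so even slight doubt clears the bar.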

The calibration for what warrants escalation lives in `~/.claude/plugins/config/claude-for-legal/commercial-legal/CLAUDE.md`, not in this skill. Check the playbook's stated position, its fallbacks, and its "automatic escalation regardless of dollar value" list:

- **Clearly inside the fallback range:** no escalation needed.
- **Clearly outside the range, or on the automatic-escalation list:** escalate.
- **Uncertain (the term is ambiguous, novel, or only arguably inside the range):** escalate anyway, and note the uncertainty explicitly. The draft states the specific question the approver needs to decide and why the skill couldn't confidently place the term inside the fallback range. The approver resolves the uncertainty; the skill does not.

Do not suppress an escalation because over-escalation might train approvers to skim. That's an approver-experience problem the attorney solves by adjusting thresholds in the playbook, not a problem the skill solves by making its own subjective call on a term it's uncertain about.

If a term comes up that the playbook doesn't address, don't guess the threshold — ask the reviewing attorney whether this class of issue should escalate, and offer to record the answer in `~/.claude/plugins/config/claude-for-legal/commercial-legal/CLAUDE.md` so future reviews are consistent.
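
Taken together, the calibration rules cover four cases. A minimal sketch, assuming the term has already been compared against the playbook; `Fit`, `calibrate`, and the action strings are hypothetical.

```python
from enum import Enum, auto


class Fit(Enum):
    """Hypothetical labels for how a term sits against the playbook."""
    INSIDE = auto()       # clearly inside the fallback range
    OUTSIDE = auto()      # clearly outside the range
    UNCERTAIN = auto()    # ambiguous, novel, or a stretch
    UNADDRESSED = auto()  # the playbook is silent on this class of issue


def calibrate(fit: Fit, automatic: bool = False, open_question: str = "") -> str:
    """Hypothetical helper: map a term's fit to the next action."""
    if automatic or fit is Fit.OUTSIDE:
        return "escalate"
    if fit is Fit.UNCERTAIN:
        # An uncertain escalation must carry the question for the approver.
        if not open_question:
            raise ValueError("state the question the approver needs to decide")
        return f"escalate with note: {open_question}"
    if fit is Fit.UNADDRESSED:
        return "ask the reviewing attorney and offer to record the answer"
    return "no escalation needed"
```

Only a term that is clearly inside the range, with no automatic trigger, reaches "no escalation needed".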

## What this skill does not do

- It does not approve anything. It routes.
- It does not decide between the options. The draft includes a recommendation, but the approver decides.
- It does not send the escalation message. It drafts it, and the lawyer sends it after reading.
