---
name: matter-workspace
description: >
  Manage matter workspaces — new, list, switch, close, or detach (practice-level).
  Use when a multi-client practitioner needs to create a matter, switch the active
  matter, list matters, archive a matter, or detach to practice-level context, or
  when another skill needs to know which matter it's working in.
argument-hint: "<new | list | switch | close | none> [slug]"
---

# /matter-workspace

Practitioners work across multiple clients and matters. A matter workspace keeps one client's or engagement's context separate from every other. This command manages those workspaces.

## Subcommands

- `/commercial-legal:matter-workspace new <slug>` — create a new matter workspace, run a short intake, write `matter.md`
- `/commercial-legal:matter-workspace list` — list matters with status and active flag
- `/commercial-legal:matter-workspace switch <slug>` — set the active matter
- `/commercial-legal:matter-workspace close <slug>` — archive a matter (move to `~/.claude/plugins/config/claude-for-legal/commercial-legal/matters/_archived/`, never delete)
- `/commercial-legal:matter-workspace none` — detach from any active matter, work at practice-level only

## Instructions

1. Read `~/.claude/plugins/config/claude-for-legal/commercial-legal/CLAUDE.md` — confirm the `## Matter workspaces` section is populated. If `Enabled` is `✗`, tell the user: "Matter workspaces are off — you're configured as an in-house practice with one client, so the plugin works from practice-level context automatically. If you actually work across multiple clients, re-run `/commercial-legal:cold-start-interview --redo` and select a private-practice setting. Otherwise, you don't need `/matter-workspace` at all." Don't error — the disabled state is the expected one for in-house users.
2. Follow the per-subcommand steps under `## Subcommand logic` below.
3. Dispatch on the first token of `$ARGUMENTS`:
   - `new` → run the intake interview, write `~/.claude/plugins/config/claude-for-legal/commercial-legal/matters/<slug>/matter.md`, seed `history.md` and `notes.md`.
   - `list` → enumerate `~/.claude/plugins/config/claude-for-legal/commercial-legal/matters/*/matter.md`, print a table, mark the active matter, and show archived matters under a separate heading.
   - `switch` → update the `Active matter:` line in the practice-level CLAUDE.md.
   - `close` → log the close date in `history.md`, move `~/.claude/plugins/config/claude-for-legal/commercial-legal/matters/<slug>/` to `~/.claude/plugins/config/claude-for-legal/commercial-legal/matters/_archived/<slug>/`, and reset `Active matter:` if it pointed at this slug.
   - `none` → set `Active matter:` to `none — practice-level context only`.
4. Show the user what will change and get confirmation before writing.
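The enabled check and the dispatch step can be sketched as follows. This is an illustration of the logic, not a script the plugin is known to ship. The function names are hypothetical, and the practice-level CLAUDE.md writes the flag with a bold label, as in `**Enabled:** ✗`.

```python
import re
from typing import Optional, Tuple

SUBCOMMANDS = {"new", "list", "switch", "close", "none"}
NEEDS_SLUG = {"new", "switch", "close"}


def workspaces_enabled(claude_md: str) -> bool:
    """Hypothetical helper: False when the section marks Enabled as ✗."""
    # Capture everything from the heading to the next level-2 heading or end of file.
    section = re.search(
        r"^## Matter workspaces[ \t]*$(.*?)(?=^## |\Z)", claude_md, re.M | re.S
    )
    if section is None:
        raise ValueError("'## Matter workspaces' section is missing")
    # The flag is a "**Enabled:** <mark>" line.
    flag = re.search(r"^\*\*Enabled:\*\*[ \t]*(\S+)", section.group(1), re.M)
    if flag is None:
        raise ValueError("'Enabled' flag is not populated")
    return flag.group(1) != "✗"


def parse_arguments(arguments: str) -> Tuple[str, Optional[str]]:
    """Hypothetical helper: split $ARGUMENTS into (subcommand, slug)."""
    tokens = arguments.split()
    if not tokens or tokens[0] not in SUBCOMMANDS:
        raise ValueError("usage: <new | list | switch | close | none> [slug]")
    command = tokens[0]
    if command not in NEEDS_SLUG:
        return command, None
    if len(tokens) < 2:
        raise ValueError(f"'{command}' needs a slug")
    return command, tokens[1]
```

A disabled workspace returns `False` instead of raising, which matches the rule that the off state is expected and not an error.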

## Notes

- A skill working in one matter never reads another matter's files unless `Cross-matter context` is `on` in the practice-level CLAUDE.md, and even then only when the user explicitly asks.
- Archiving is not deletion — closed matters remain readable for retention/conflicts purposes.
- Slugs are lowercase with hyphens. If a slug is reused across archived and active, the archived one is preserved under `_archived/<slug>/`.

---

Multi-client practitioners (private practice: solo, small firm, large firm) work across many matters. Context from one must not leak into another. This skill is the thin file-management layer that keeps matters separate.

**Default state is off.** In-house users never see matter workspaces; they run at practice level only. Matter workspaces turn on at cold-start for private-practice users, or by editing `## Matter workspaces` in the practice-level CLAUDE.md. If `Enabled` is `✗`, no subcommand runs; step 1 of the Instructions above explains the disabled state and suggests `/commercial-legal:cold-start-interview --redo` for users who actually need matter isolation.

## Storage layout

All matter data lives under:

```
~/.claude/plugins/config/claude-for-legal/commercial-legal/
├── CLAUDE.md                       # practice-level profile
└── matters/
    ├── <slug>/
    │   ├── matter.md               # client, counterparty, matter type, key facts, overrides
    │   ├── history.md              # dated log of events, decisions, drafts, reviews
    │   ├── notes.md                # free-form working notes
    │   └── outputs/                # skill outputs for this matter (optional subfolder)
    └── _archived/
        └── <slug>/                 # closed matters — readable but not active
```

Slugs are lowercase with hyphens. Examples: `acme-msa-2026`, `zenith-renewal`, `vendor-xyz-nda`.
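A minimal sketch of the slug rule and the folder layout, with hypothetical function names. It allows lowercase letters, hyphens, and digits (as in `acme-msa-2026`). `base` stands for the `commercial-legal/` config folder.

```python
import re
from pathlib import Path

# Lowercase letters, digits, and hyphens.
SLUG_PATTERN = re.compile(r"[a-z0-9-]+")


def is_valid_slug(slug: str) -> bool:
    """Hypothetical helper: True if the whole string matches the slug rule."""
    return SLUG_PATTERN.fullmatch(slug) is not None


def matter_dir(base: Path, slug: str, archived: bool = False) -> Path:
    """Hypothetical helper: folder for an active or archived matter."""
    if not is_valid_slug(slug):
        raise ValueError(f"invalid slug: {slug!r}")
    matters = base / "matters"
    return matters / "_archived" / slug if archived else matters / slug
```

Under this pattern, underscores, dots, and slashes are rejected, so a slug cannot collide with `_archived` or point outside `matters/`.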

## Active matter is in the practice CLAUDE.md

The `Active matter:` line under `## Matter workspaces` in the practice-level CLAUDE.md is the single source of truth. Switching a matter edits that line. No separate state file.
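Another skill that needs to know its matter could read that line roughly like this. The function name is hypothetical, and the practice-level CLAUDE.md writes the line with a bold label, as in `**Active matter:** none`.

```python
import re
from typing import Optional

# The detached values; \u2014 is the dash character used in the longer literal string.
DETACHED = {"none", "none \u2014 practice-level context only"}


def read_active_matter(claude_md: str) -> Optional[str]:
    """Hypothetical helper: the active slug, or None when detached."""
    # Only look inside the "## Matter workspaces" section.
    section = re.search(
        r"^## Matter workspaces[ \t]*$(.*?)(?=^## |\Z)", claude_md, re.M | re.S
    )
    if section is None:
        raise ValueError("'## Matter workspaces' section is missing")
    # "**Active matter:** <value>" line with a bold label.
    line = re.search(
        r"^\*\*Active matter:\*\*[ \t]*(.+?)[ \t]*$", section.group(1), re.M
    )
    if line is None:
        raise ValueError("'Active matter:' line is missing")
    value = line.group(1)
    return None if value in DETACHED else value
```

Comparing against the full detached strings, rather than a `none` prefix, keeps a slug that happens to start with `none` from being misread as detached.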

## Subcommand logic

### `new <slug>`

1. Confirm that neither `matters/<slug>/` nor `matters/_archived/<slug>/` already exists. If either does, ask the user to pick a different slug.
2. Run the intake interview:
   - **Client** (the party we represent, or the internal business unit if in-house)
   - **Counterparty** (the other side — may be multiple)
   - **Matter type** (read the plugin's practice profile for typical categories; for commercial-legal: vendor MSA | customer agreement | NDA | SaaS subscription | amendment | renewal | other)
   - **Confidentiality level** (standard | heightened | clean-team — heightened prompts extra care in cross-matter settings)
   - **Key facts** (2–5 sentences: what this matter is about, who the stakeholders are, what's at stake)
   - **Matter-specific overrides to the practice playbook** (e.g., "client requires a 24-month limitation-of-liability (LoL) cap, not 12", "counterparty is a strategic partner; use a relationship-preserving tone")
   - **Related matters** (slugs of any connected matters)
3. Write `matters/<slug>/matter.md` using the template below.
4. Seed `matters/<slug>/history.md` with a single "Opened" entry.
5. Create an empty `matters/<slug>/notes.md`.
6. Do **not** auto-switch to the new matter. Ask: "Want to switch to `<slug>` now? (`/commercial-legal:matter-workspace switch <slug>`)"
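The file-writing half of these steps might look like the sketch below, assuming the intake has already produced the text of `matter.md`. The function name, its parameters, and the sample matter are hypothetical.

```python
import tempfile
from datetime import date
from pathlib import Path


def create_matter(matters: Path, slug: str, title: str, matter_md: str, opened: date) -> Path:
    """Hypothetical helper: write matter.md, seed history.md, create notes.md."""
    target = matters / slug
    # Step 1: the slug must be unused among both active and archived matters.
    if target.exists() or (matters / "_archived" / slug).exists():
        raise FileExistsError(f"slug already used: {slug}")
    target.mkdir(parents=True)
    (target / "matter.md").write_text(matter_md, encoding="utf-8")
    history = (
        f"# History: {title}\n\n"
        "Append-only event log. Most recent at top.\n\n---\n\n"
        f"## {opened.isoformat()} \u2014 Matter opened\n\n"
        f"Intake completed. Slug: `{slug}`. Status: active.\n"
    )
    (target / "history.md").write_text(history, encoding="utf-8")
    (target / "notes.md").touch()  # empty file
    return target


# Usage in a throwaway folder with placeholder content.
demo_matters = Path(tempfile.mkdtemp()) / "matters"
created = create_matter(
    demo_matters, "acme-msa-2026", "Acme sample", "# Matter: Acme sample\n", date(2026, 1, 15)
)
```

The function never touches CLAUDE.md, so creating a matter cannot switch to it by accident.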

### `list`

Enumerate `matters/*/matter.md`. Read each file's front-matter or first few lines to extract status. Print a table:

| Slug | Client | Matter type | Status | Opened | Active |
|---|---|---|---|---|---|

Mark the currently active matter with `*` in the Active column. Include `_archived/*` under a separate "Archived" heading if any archived matters exist.
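One way to build that output, assuming each `matter.md` follows the `matter.md` template in this file. The function names, the `## Archived` heading level, and the sample data are hypothetical.

```python
import re
import tempfile
from pathlib import Path
from typing import Optional


def field(text: str, pattern: str) -> str:
    """Hypothetical helper: first capture group, with pipes escaped for a table cell."""
    match = re.search(pattern, text, re.M)
    return match.group(1).strip().replace("|", "\\|") if match else ""


def table(folder: Path, active: Optional[str]) -> str:
    """Hypothetical helper: one row per <folder>/*/matter.md."""
    rows = [
        "| Slug | Client | Matter type | Status | Opened | Active |",
        "|---|---|---|---|---|---|",
    ]
    for path in sorted(folder.glob("*/matter.md")):
        text = path.read_text(encoding="utf-8")
        slug = path.parent.name
        cells = [
            slug,
            field(text, r"^\*\*Client:\*\*(.*)$"),
            # First non-blank, non-heading line after "## Matter type".
            field(text, r"^## Matter type\s+(?!#)(\S.*)$"),
            field(text, r"^\*\*Status:\*\*(.*)$"),
            field(text, r"^\*\*Opened:\*\*(.*)$"),
            "*" if slug == active else "",
        ]
        rows.append("| " + " | ".join(cells) + " |")
    return "\n".join(rows)


def list_matters(matters: Path, active: Optional[str]) -> str:
    """Hypothetical helper: active table, plus an archived table if any exist."""
    output = table(matters, active)
    archived = matters / "_archived"
    if archived.is_dir() and any(archived.glob("*/matter.md")):
        output += "\n\n## Archived\n\n" + table(archived, None)
    return output


# Usage in a throwaway folder with placeholder content.
demo_matters = Path(tempfile.mkdtemp())
(demo_matters / "acme-msa-2026").mkdir()
(demo_matters / "acme-msa-2026" / "matter.md").write_text(
    "**Opened:** 2026-01-15\n**Status:** active\n\n## Parties\n\n"
    "**Client:** Acme\n\n## Matter type\n\nvendor MSA\n",
    encoding="utf-8",
)
listing = list_matters(demo_matters, "acme-msa-2026")
```

The `*/matter.md` glob matches one level only, so archived matters (one folder deeper) never leak into the main table.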

### `switch <slug>`

1. Confirm `matters/<slug>/matter.md` exists. If not, offer `/commercial-legal:matter-workspace new <slug>`.
2. Edit the `Active matter:` line in the practice-level CLAUDE.md to `Active matter: <slug>`.
3. Show the user the matter.md summary so they can confirm they're on the right matter.
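A minimal sketch of the switch, which asks for confirmation before it writes, in line with the confirm-before-writing rule under Instructions. The function name and the `confirm` callback are hypothetical, and it edits the `**Active matter:**` line, which CLAUDE.md writes with a bold label.

```python
import re
import tempfile
from pathlib import Path
from typing import Callable


def switch_matter(base: Path, slug: str, confirm: Callable[[str], bool]) -> bool:
    """Hypothetical helper: returns True only if the line was rewritten."""
    matter = base / "matters" / slug / "matter.md"
    if not matter.is_file():
        raise FileNotFoundError(f"no active matter named {slug}")
    # Hypothetical callback: shows matter.md to the user and returns their answer.
    if not confirm(matter.read_text(encoding="utf-8")):
        return False
    profile = base / "CLAUDE.md"
    # Rewrite the "**Active matter:**" line in the file.
    text, count = re.subn(
        r"^\*\*Active matter:\*\*.*$",
        lambda _: f"**Active matter:** {slug}",
        profile.read_text(encoding="utf-8"),
        count=1,
        flags=re.M,
    )
    if count == 0:
        raise ValueError("'Active matter:' line is missing")
    profile.write_text(text, encoding="utf-8")
    return True


# Usage in a throwaway folder, with a callback that always accepts.
demo_base = Path(tempfile.mkdtemp())
(demo_base / "matters" / "zenith-renewal").mkdir(parents=True)
(demo_base / "matters" / "zenith-renewal" / "matter.md").write_text("# Matter\n", encoding="utf-8")
(demo_base / "CLAUDE.md").write_text(
    "## Matter workspaces\n**Active matter:** acme-msa-2026\n", encoding="utf-8"
)
switched = switch_matter(demo_base, "zenith-renewal", lambda summary: True)
```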

### `close <slug>`

1. Confirm `matters/<slug>/` exists.
2. Add a "Closed" entry with today's date to `matters/<slug>/history.md`, above the existing entries (the log is most recent at top).
3. Move `matters/<slug>/` → `matters/_archived/<slug>/`.
4. If the closed matter was the active matter, set `Active matter:` to `none — practice-level context only`.
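The four steps can be sketched as follows. The function name is hypothetical. The sketch refuses to overwrite an existing archive folder, since an archived matter is preserved under `_archived/<slug>/`, and it matches the `**Active matter:**` line, which CLAUDE.md writes with a bold label.

```python
import re
import shutil
import tempfile
from datetime import date
from pathlib import Path

DETACHED = "none \u2014 practice-level context only"


def close_matter(base: Path, slug: str, today: date) -> Path:
    """Hypothetical helper: log, archive, and detach if the matter was active."""
    source = base / "matters" / slug
    target = base / "matters" / "_archived" / slug
    if not source.is_dir():
        raise FileNotFoundError(f"no active matter named {slug}")
    if target.exists():  # never overwrite an archived matter
        raise FileExistsError(f"archive already holds {slug}")

    # Insert the entry just below the "---" rule so it sits above older entries.
    history = source / "history.md"
    header, rule, entries = history.read_text(encoding="utf-8").partition("\n---\n")
    if not rule:
        raise ValueError("history.md has no '---' rule")
    entry = f"\n## {today.isoformat()} \u2014 Closed\n"
    history.write_text(header + rule + entry + entries, encoding="utf-8")

    target.parent.mkdir(exist_ok=True)
    shutil.move(str(source), str(target))

    # The pattern matches only when this slug is the active matter.
    profile = base / "CLAUDE.md"
    text = re.sub(
        rf"^\*\*Active matter:\*\* {re.escape(slug)}[ \t]*$",
        lambda _: f"**Active matter:** {DETACHED}",
        profile.read_text(encoding="utf-8"),
        flags=re.M,
    )
    profile.write_text(text, encoding="utf-8")
    return target


# Usage in a throwaway folder with placeholder content.
demo_base = Path(tempfile.mkdtemp())
(demo_base / "matters" / "zenith-renewal").mkdir(parents=True)
(demo_base / "matters" / "zenith-renewal" / "history.md").write_text(
    "# History\n\n---\n\n## 2026-01-15 \u2014 Matter opened\n", encoding="utf-8"
)
(demo_base / "CLAUDE.md").write_text("**Active matter:** zenith-renewal\n", encoding="utf-8")
archived = close_matter(demo_base, "zenith-renewal", date(2026, 3, 1))
```

The sketch leaves `**Status:**` in `matter.md` unchanged because the steps do not call for editing it; the folder location is what marks the matter as archived.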

### `none`

After confirming with the user, set `Active matter:` in the practice-level CLAUDE.md to `none — practice-level context only`.
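As a rough illustration, detaching is a one-line rewrite of the profile text. The function name is hypothetical, and the sketch edits the `**Active matter:**` line, which CLAUDE.md writes with a bold label.

```python
import re

DETACHED = "none \u2014 practice-level context only"


def detach(claude_md: str) -> str:
    """Hypothetical helper: return the profile text with no active matter."""
    # Rewrite the "**Active matter:**" line in the file.
    text, count = re.subn(
        r"^\*\*Active matter:\*\*.*$",
        lambda _: f"**Active matter:** {DETACHED}",
        claude_md,
        count=1,
        flags=re.M,
    )
    if count == 0:
        raise ValueError("'Active matter:' line is missing")
    return text
```

Returning the new text instead of writing it leaves room to show the change and confirm first. No matter folder is touched, and running it twice gives the same result.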

## `matter.md` template

```markdown
[WORK-PRODUCT HEADER — per plugin config ## Outputs — differs by role; see `## Who's using this` in the practice-level CLAUDE.md]

# Matter: [Client] — [short description]

**Slug:** [slug]
**Opened:** [YYYY-MM-DD]
**Status:** active
**Confidentiality:** [standard / heightened / clean-team]

---

## Parties

**Client:** [name]
**Counterparty:** [name(s)]

## Matter type

[vendor MSA | customer agreement | NDA | SaaS subscription | amendment | renewal | other — with one-line rationale]

## Key facts

[2–5 sentences. What this matter is about. Who the stakeholders are. What's at stake. What makes it different from the default playbook.]

## Matter-specific overrides

*Any deviation from the practice-level playbook that applies to this matter and only this matter.*

- [e.g., "LoL cap: client requires 24 months, not house standard 12."]
- [e.g., "Tone: relationship-preserving — counterparty is a strategic partner."]
- [e.g., "Governing law: must be English law, not Delaware."]

## Related matters

- [slug — one line why related]

## Notes on confidentiality

[If heightened or clean-team, describe why. Who may see matter files. Whether cross-matter context is permissible even if globally on.]
```

## `history.md` seed

```markdown
# History: [Client] — [short description]

Append-only event log. Most recent at top.

---

## [YYYY-MM-DD] — Matter opened

Intake completed. Slug: `[slug]`. Status: active.
[Any initial context worth preserving beyond matter.md — e.g., "Opened in response to inbound MSA draft from [counterparty]."]
```
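"Append-only" and "most recent at top" together mean new entries go directly under the `---` rule while older entries stay unchanged. A minimal sketch, assuming the file keeps the seed layout above; the function name and sample entries are hypothetical.

```python
from datetime import date


def add_history_entry(history: str, day: date, title: str, body: str) -> str:
    """Hypothetical helper: insert a dated entry above all existing entries."""
    # Assumption: the first "---" line separates the header from the entries.
    header, rule, entries = history.partition("\n---\n")
    if not rule:
        raise ValueError("history.md has no '---' rule")
    entry = f"\n## {day.isoformat()} \u2014 {title}\n\n{body}\n"
    return header + rule + entry + entries


# Usage with placeholder entries.
seed = (
    "# History: sample\n\nAppend-only event log. Most recent at top.\n\n---\n\n"
    "## 2026-01-15 \u2014 Matter opened\n\nIntake completed.\n"
)
updated = add_history_entry(seed, date(2026, 2, 2), "Draft reviewed", "First-pass review done.")
```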

## Cross-matter context

The practice-level CLAUDE.md has a `Cross-matter context:` flag. When it's `off` (the default), a skill working in matter A **never reads** files in `matters/B/` for any other `B`. Period. This is the confidentiality guarantee the setting exists to provide.

When it's `on`, a skill may read files across matter folders only when the user explicitly asks it to (e.g., "compare our position on liability caps across the last five vendor matters"). Even when `on`, the default is to load only the active matter unless the user asks for a cross-matter view.
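The two rules combine into a single read check, sketched here with hypothetical names. Two assumptions: archived matters count as other matters, and `target_allows` stands in for the per-matter answer recorded under `## Notes on confidentiality` in `matter.md`.

```python
from pathlib import Path
from typing import Optional


def may_read(
    matters: Path,
    path: Path,
    active: Optional[str],
    cross_matter: str,
    user_asked: bool,
    target_allows: bool = True,  # hypothetical per-matter confidentiality answer
) -> bool:
    """Hypothetical helper: may a skill in the active matter read this file?"""
    # Resolve first so ".." segments and symlinks cannot disguise the real location.
    matters, path = matters.resolve(), path.resolve()
    if matters not in path.parents:
        return True  # outside matters/, so this flag does not apply
    if active is not None and (matters / active) in path.parents:
        return True  # the active matter's own files
    # Any other matter, archived ones included (assumption).
    return cross_matter == "on" and user_asked and target_allows
```

Every condition on the last line must hold, so a missing or misspelled flag value behaves like `off`.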

## What this skill does not do

- **Run a conflicts check.** Conflicts are the practitioner's/firm's job; the intake captures what the user declares.
- **Enforce retention.** Closing archives a matter; it does not delete. Retention policy is out of scope.
- **Auto-route outputs.** The substantive skill decides where to write; this skill tells it *which folder* is active, not what to put in it.
- **Decide whether cross-matter is appropriate.** It reads the flag and obeys.
