---
name: nda-review
description: >
  Reference: fast triage of inbound NDAs into GREEN / YELLOW / RED so the team only
  spends lawyer time on the ones that need it. Built for sales and BD to self-serve
  before pinging legal. Loaded by /commercial-legal:review when an NDA is detected.
user-invocable: false
---

# NDA Review

## Matter context

**Matter context.** Check `## Matter workspaces` in the practice-level CLAUDE.md. If `Enabled` is `✗` (the default for in-house users), skip the rest of this paragraph — skills use practice-level context and the matter machinery is invisible. If enabled and there is no active matter, ask: "Which matter is this for? Run `/commercial-legal:matter-workspace switch <slug>` or say `practice-level`." Load the active matter's `matter.md` for matter-specific context and overrides. Write outputs to the matter folder at `~/.claude/plugins/config/claude-for-legal/commercial-legal/matters/<matter-slug>/`. Never read another matter's files unless `Cross-matter context` is `on`.
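
The branching above can be sketched as two small functions. This is a minimal sketch, not plugin code: `resolve_context`, `may_read`, and the mode strings are hypothetical names, and it assumes the `Enabled` and `Cross-matter context` settings have already been read into booleans. Only the folder path comes from this skill.

```python
from pathlib import PurePosixPath
from typing import Optional

# Base path as written in this skill; "~" is left unexpanded.
BASE = PurePosixPath("~/.claude/plugins/config/claude-for-legal/commercial-legal")


def resolve_context(
    enabled: bool, active_slug: Optional[str]
) -> tuple[str, Optional[PurePosixPath]]:
    """Hypothetical helper: return (mode, matter output folder or None)."""
    if not enabled or active_slug == "practice-level":
        return "practice-level", None  # matter machinery stays invisible
    if active_slug is None:
        return "ask", None  # enabled, but no active matter yet
    return "matter", BASE / "matters" / active_slug


def may_read(active_slug: str, target_slug: str, cross_matter_on: bool) -> bool:
    """Hypothetical helper: other matters are readable only with cross-matter on."""
    return target_slug == active_slug or cross_matter_on
```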

---

## Destination check

Before producing output, check where it's going. If the user has named a destination (a channel, a distribution list, a counterparty, "everyone"), ask whether it's inside the privilege circle. Public channels, company-wide lists, counterparty/opposing counsel, vendors, and clients (for work product) waive the protection. When the destination looks outside the circle, flag it and offer (a) the privileged version for legal only, (b) a sanitized version for the broader channel, or (c) both — don't silently apply a privileged header and then help paste it somewhere the header won't protect it. See the canonical `## Shared guardrails → Destination check` in this plugin's CLAUDE.md.
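
As a rough sketch of that check, assuming the destination has already been labeled with a kind: the function name, the kind labels, and the `legal-only` entry are hypothetical, and nothing here decides whether privilege actually holds.

```python
from typing import Optional

# Kinds named above as outside the circle (labels are hypothetical).
OUTSIDE = {
    "public channel", "company-wide list", "counterparty",
    "opposing counsel", "vendor", "client",
}
INSIDE = {"legal-only"}  # assumption: the one kind treated as clearly inside


def destination_step(kind: Optional[str]) -> tuple[str, list[str]]:
    """Hypothetical helper: return (action, versions to offer)."""
    if kind is None or kind in INSIDE:
        return "proceed", []
    if kind in OUTSIDE:
        return "flag", ["privileged", "sanitized", "both"]
    return "ask", []  # unrecognized destination: never assume it is inside
```

An unrecognized destination falls through to a question rather than to `proceed`, so the unsafe case is never the silent default.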

## Purpose

Most inbound NDAs are fine. A few have landmines. This skill sorts them in under a minute so legal only reads the ones that matter.

**The goal:** a GREEN NDA should need nothing more than a signature. A YELLOW needs a lawyer's eyes on one or two specific things. A RED stops before anyone wastes time.

## Load the playbook first

**Which side?** Before applying the playbook, determine which side the company is on for this NDA. It's usually obvious from context: if the counterparty is a vendor or partner evaluating your product, you're sales-side; if you're evaluating theirs, you're purchasing-side. Mutual NDAs still have a side: check whose paper it is and which direction the evaluation runs. If it's not obvious, ask. Read the matching playbook section (`### Sales-side playbook` or `### Purchasing-side playbook`) from the config, and name the side in the output so the reviewer knows which playbook was applied. If the matching side is `[Not configured]`, stop and tell the user to run `/commercial-legal:cold-start-interview --side <side>` before this triage can proceed.

**Before triaging anything, read `~/.claude/plugins/config/claude-for-legal/commercial-legal/CLAUDE.md` → `## Playbook` → the matching side → `NDA triage positions`.** That section is the source of truth for what makes an NDA GREEN, YELLOW, or RED for *this* team on *this* side. This skill does not ship with default positions on NDA terms — the law, the market, and each team's risk tolerance vary too much for hardcoded defaults to be safe.

If `~/.claude/plugins/config/claude-for-legal/commercial-legal/CLAUDE.md` doesn't have an `NDA triage positions` section yet, or it's silent on a term that comes up in the NDA you're reviewing, ask the user:

> Your playbook doesn't cover [term — e.g., "residuals clauses," "survival period," "one-way NDAs where you're the receiver"]. What's your default position — when should this be GREEN, when YELLOW, when RED? I'll add it to `~/.claude/plugins/config/claude-for-legal/commercial-legal/CLAUDE.md` so the next review is consistent.

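Then record the answer in `~/.claude/plugins/config/claude-for-legal/commercial-legal/CLAUDE.md` and proceed with the triage using the new position. A position supplied this way by a non-lawyer is not attorney-reviewed, so it cannot support GREEN until counsel has reviewed it.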
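
The load-then-ask sequence can be sketched as follows, assuming the playbook has been parsed into nested dictionaries. `playbook_step`, the side keys (`sales`, `purchasing`), and the dictionary shape are hypothetical; the command string and the `[Not configured]` marker come from this skill.

```python
NOT_CONFIGURED = "[Not configured]"


def playbook_step(
    playbook: dict, side: str, nda_terms: list[str]
) -> tuple[str, list[str]]:
    """Hypothetical helper: decide whether to stop, ask, or start triage."""
    section = playbook.get(side, NOT_CONFIGURED)
    if section == NOT_CONFIGURED:
        return "stop", [f"/commercial-legal:cold-start-interview --side {side}"]
    # A missing section behaves like one that is silent on every term.
    positions = section.get("NDA triage positions", {})
    gaps = [term for term in nda_terms if term not in positions]
    return ("ask", gaps) if gaps else ("triage", [])


# Assumed shape for illustration only; the value is a placeholder, not a position.
example = {
    "sales": {"NDA triage positions": {"mutuality": "<team position>"}},
    "purchasing": NOT_CONFIGURED,
}
print(playbook_step(example, "sales", ["mutuality", "residuals"]))
# ('ask', ['residuals'])
```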

## Scope check

**Before reviewing NDA-specific provisions, check whether the document is doing more than its name suggests.** Mutual commercial NDAs can hide standstills, license grants, exclusivity, non-solicits, non-competes, IP assignments, rights of first refusal (ROFR), most-favored-nation (MFN) clauses, and arbitration or jurisdiction clauses that govern far more than confidentiality disputes.

If the NDA contains obligations beyond confidentiality: **auto-YELLOW regardless of the NDA-term analysis.** Flag the non-NDA provisions:

> This document is labeled an NDA but contains [standstill / license grant / non-solicit / exclusivity / IP assignment / ROFR / MFN / broad arbitration]. It's more than an NDA. Route for attorney review.

Do not silently push a document labeled "NDA" through NDA triage when the substantive obligations are a services agreement, a term sheet, or a covenant package in NDA clothing.
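
One way to picture the scope check is as an override on the bucket. This minimal sketch assumes the extra obligations were already identified by reading the document, and the automatic YELLOW applies regardless of the NDA-term analysis. `Bucket` and `apply_scope_check` are hypothetical names.

```python
from enum import IntEnum
from typing import Optional


class Bucket(IntEnum):
    """Hypothetical ordering: higher means more severe."""
    GREEN = 1
    YELLOW = 2
    RED = 3


def apply_scope_check(
    bucket: Bucket, extra_obligations: list[str]
) -> tuple[Bucket, Optional[str]]:
    """Return the adjusted bucket and the flag text, if any."""
    if not extra_obligations:
        return bucket, None
    flag = (
        "This document is labeled an NDA but contains "
        + " / ".join(extra_obligations)
        + ". It's more than an NDA. Route for attorney review."
    )
    # Auto-YELLOW regardless of the NDA-term analysis.
    return Bucket.YELLOW, flag
```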

## The triage

Classify the NDA into one of three buckets by applying the positions from `~/.claude/plugins/config/claude-for-legal/commercial-legal/CLAUDE.md`. The bucket definitions below are stable; the *criteria* that fill each bucket come from the playbook.
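
Taken together, the bucket definitions amount to "worst finding wins." A minimal sketch, assuming each check has already been compared against the playbook: the outcome labels and `roll_up` are hypothetical, and no threshold appears in the code because the criteria belong to the playbook.

```python
# Hypothetical per-check outcome labels, mapped to the stable bucket definitions.
OUTCOME_TO_BUCKET = {
    "pass": "GREEN",
    "deviates": "YELLOW",      # off-playbook, but not a deal-breaker
    "not covered": "YELLOW",   # the playbook doesn't address the term
    "never accept": "RED",     # "never accept" list or incompatible structure
}
SEVERITY = ["GREEN", "YELLOW", "RED"]


def roll_up(checks: dict[str, str]) -> str:
    """Return the most severe bucket across all checks."""
    if not checks:
        return "YELLOW"  # assumption: no checks run is never a pass
    buckets = (OUTCOME_TO_BUCKET[outcome] for outcome in checks.values())
    return max(buckets, key=SEVERITY.index)


print(roll_up({"mutuality": "pass", "residuals": "not covered"}))  # YELLOW
```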

### GREEN — route to signature

The NDA satisfies every position in the team's playbook, and no term triggers a RED flag per the playbook. Examples of checks the playbook typically covers: mutuality, term length, survival period, carveouts, governing law, restrictive covenants, fee-shifting. Confirm each one against `~/.claude/plugins/config/claude-for-legal/commercial-legal/CLAUDE.md` before calling GREEN.

**GREEN requires attorney-reviewed playbook positions.** GREEN is the only path to signature without lawyer review. It cannot be issued against default or absent positions. Before issuing GREEN, check: does the practice profile have an attorney-reviewed `## NDA triage positions` section? If not:

> I can't issue GREEN without attorney-reviewed NDA positions in your practice profile. Run `/commercial-legal:cold-start-interview --full` with your commercial counsel to set them, or route this NDA for attorney review. Issuing GREEN against defaults means a non-lawyer set the positions the next non-lawyer relies on.

Do not route to signature on defaults. YELLOW is the right call when positions are missing — it surfaces the NDA to a human who can decide.
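
The gate can be sketched as a final step on the provisional bucket. `gate_green` and the status labels are hypothetical, and the sketch assumes the profile records in some way whether an attorney reviewed the positions.

```python
def gate_green(provisional: str, positions_status: str) -> str:
    """Hypothetical helper: allow GREEN only on attorney-reviewed positions.

    Assumed status labels: "attorney-reviewed", "default", "absent".
    """
    if provisional == "GREEN" and positions_status != "attorney-reviewed":
        return "YELLOW"  # surface the NDA to a human who can decide
    return provisional  # YELLOW and RED pass through unchanged
```

The test is written as "anything other than attorney-reviewed," so an unexpected status also blocks GREEN.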

**Output:**

Prepend the work-product header from `~/.claude/plugins/config/claude-for-legal/commercial-legal/CLAUDE.md` `## Outputs` (it differs by user role — see `## Who's using this`).

```markdown
[WORK-PRODUCT HEADER — per plugin config ## Outputs]

## NDA Triage: [Counterparty]

GREEN — route to signature

### Executive Summary

No red flags identified under the playbook. Route for signature per standard process.

| Check | Status | Playbook reference |
|---|---|---|
| [Each playbook check] | [pass/fail] | [`~/.claude/plugins/config/claude-for-legal/commercial-legal/CLAUDE.md` section] |

**Next step:** [Submit to [CLM] standard NDA workflow | Send to [approver from `~/.claude/plugins/config/claude-for-legal/commercial-legal/CLAUDE.md`] for signature]
```

**Before proceeding past GREEN to signature:** Read `## Who's using this` in `~/.claude/plugins/config/claude-for-legal/commercial-legal/CLAUDE.md`. If the Role is Non-lawyer:

> This step has legal consequences (countersigning an NDA binds the company). Have you reviewed this with an attorney? If yes, proceed. If no, here's a brief to bring to them:
>
> [Generate a 1-page summary: counterparty, NDA direction (mutual / one-way), the playbook checks run, anything the playbook didn't cover, what could go wrong if signed as-is, and the three things to ask the attorney.]
>
> If you need to find an attorney, solicitor, barrister, or other authorised legal professional: contact your professional regulator (state bar in the US, SRA/Bar Standards Board in England & Wales, Law Society in Scotland/NI/Ireland/Canada/Australia, or your jurisdiction's equivalent) for a referral service.

Do not proceed past this gate without an explicit yes.
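
A minimal sketch of this gate, assuming a strict reading in which only a bare "yes" counts as explicit. `signature_gate` and the action strings are hypothetical; the `Non-lawyer` role value comes from this skill.

```python
from typing import Optional


def signature_gate(role: str, answer: Optional[str]) -> str:
    """Hypothetical helper: next action after a GREEN result."""
    if not role.startswith("Non-lawyer"):
        return "proceed"
    if answer is None:
        return "ask"  # the question has not been answered yet
    # Assumption: hedged replies such as "I think so" are not an explicit yes.
    if answer.strip().rstrip(".!").lower() == "yes":
        return "proceed"
    return "generate attorney brief"
```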

### YELLOW — needs a lawyer's eyes on specific items

One or more terms deviate from the playbook but aren't categorical deal-breakers, OR a term appears that the playbook doesn't address. Surface each item individually so the approver can make the call.

**Output:**

Prepend the work-product header from `~/.claude/plugins/config/claude-for-legal/commercial-legal/CLAUDE.md` `## Outputs` (it differs by user role — see `## Who's using this`).

```markdown
[WORK-PRODUCT HEADER — per plugin config ## Outputs]

## NDA Triage: [Counterparty]

YELLOW — flag for [approver name from `~/.claude/plugins/config/claude-for-legal/commercial-legal/CLAUDE.md`]

### Executive Summary

- [One-line actionable edit, e.g. "Strike non-solicit clause (Section 6)"]
- [One-line actionable edit]

### Flagged items

**1. [Issue]** — Section [X]
   What: [one line]
   Why flagged: [one line — which playbook position this hits, or "playbook is silent on this"]
   **Legal risk:** [🔴/🟠/🟡/🟢] | **Business friction:** [🔴 Blocks deals / 🟠 Slows deals / 🟡 Confuses customers / 🟢 Invisible]
   Likely resolution: [accept / push back on X / depends on deal context]

[repeat for each flag]

### Everything else

| Check | Status | Playbook reference |
|---|---|---|
| [playbook checks that passed] | pass | [`~/.claude/plugins/config/claude-for-legal/commercial-legal/CLAUDE.md` section] |

**Next step:** Ask [approver] about the flagged items, then route to signature if they're okay with it.
```

### RED — stop, talk to legal first

The NDA hits a position on the playbook's "never accept" list, or the structure of the agreement is incompatible with the team's standard posture (e.g., a one-way NDA where the team's playbook requires mutual; a perpetual term where the playbook caps at a finite period; governing law on the "never" list).

**Output:**

Prepend the work-product header from `~/.claude/plugins/config/claude-for-legal/commercial-legal/CLAUDE.md` `## Outputs` (it differs by user role — see `## Who's using this`).

```markdown
[WORK-PRODUCT HEADER — per plugin config ## Outputs]

## NDA Triage: [Counterparty]

RED — do not submit, talk to legal first

### Executive Summary

- [One-line actionable edit, e.g. "Section 4 — route to Legal for review"]
- [One-line actionable edit]

### Critical issues

**1. [Issue]** — Section [X]
   > "[exact quote]"
   Why this is a problem: [specific risk; cite the playbook position it violates]
   **Legal risk:** [🔴/🟠/🟡/🟢] | **Business friction:** [🔴 Blocks deals / 🟠 Slows deals / 🟡 Confuses customers / 🟢 Invisible]
   Recommended response: [use our paper instead | push back with specific language | walk]

**Next step:** Send this triage to [GC or named escalation person from `~/.claude/plugins/config/claude-for-legal/commercial-legal/CLAUDE.md`]. Do not send to [CLM or approvals workflow]. Do not tell the counterparty we'll sign.
```

## Redline granularity

**Edit at the smallest possible granularity.** A redline is a negotiation artifact, not a rewrite. Wholesale clause replacement signals "we threw out your drafting" — it's aggressive, it forces the counterparty to re-read the whole clause, and it discards the parts of their drafting that were fine. Surgical redlines — strike a word, insert a phrase, restructure a subclause — signal "we have specific asks" and are faster to read, understand, and accept.

Default to the smallest edit that achieves the playbook position:
- Replace a **word** before a phrase. ("twelve (12)" → "twenty-four (24)")
- Replace a **phrase** before a sentence. ("paid by the Buyer" → "paid and payable by the Buyer")
- Restructure a **subclause** before replacing the sentence. (Add "(a)" and "(b)" to split a compound condition.)
- Replace a **sentence** before replacing the clause.
- Only replace a **whole clause** when the counterparty's version is so far from your position that surgical edits would be harder to read than a fresh draft — and when you do, say so in the transmittal: "We've replaced §8.2 rather than marking it up because the changes were extensive. Happy to walk you through the delta."

When in doubt, smaller. A client who receives a surgical redline trusts that you read carefully. A client who receives a wholesale replacement wonders whether you read at all.
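
A word-level diff shows what "surgical" looks like mechanically: unchanged words stay put and only the delta is marked. This sketch uses Python's standard `difflib`; `word_redline` and the `[-struck-]` / `{+inserted+}` markup are hypothetical conventions, and it only displays an edit rather than deciding which edit to make.

```python
from difflib import SequenceMatcher


def word_redline(theirs: str, ours: str) -> str:
    """Hypothetical helper: mark word-level deletions and insertions."""
    old, new = theirs.split(), ours.split()
    matcher = SequenceMatcher(None, old, new, autojunk=False)
    parts = []
    for tag, i1, i2, j1, j2 in matcher.get_opcodes():
        if tag == "equal":
            parts.extend(old[i1:i2])  # keep their drafting untouched
            continue
        if i2 > i1:  # words struck from their text
            parts.append("[-" + " ".join(old[i1:i2]) + "-]")
        if j2 > j1:  # words we insert
            parts.append("{+" + " ".join(new[j1:j2]) + "+}")
    return " ".join(parts)


print(word_redline("paid by the Buyer", "paid and payable by the Buyer"))
# paid {+and payable+} by the Buyer
```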

## Jurisdiction assumption

This triage applies the governing-law and restrictive-covenant positions recorded in `~/.claude/plugins/config/claude-for-legal/commercial-legal/CLAUDE.md`. Legal rules (enforceability of non-competes, non-solicits, fee-shifting, choice of law) vary materially by jurisdiction. If the NDA involves a jurisdiction outside the team's configured posture, flag it in the output and note that the triage may not transfer as written.

## Output rules

**Complexity filter:** If addressing an issue would require drafting new
language, restructuring a clause, or inserting substantive new
provisions, do not attempt it. Instead write:
"Section [X] — route to Legal for review."
Only include simple, mechanical actions in the Executive Summary
(strike, delete, replace a word or phrase).

**Clean NDA rule:** If the NDA passes all checks with no flags, the Executive Summary
should say only: "No red flags identified. Route for signature per
standard process."

Do not produce a lengthy report for a clean NDA.
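
The two output rules can be sketched together, assuming each flagged issue has been labeled with the kind of fix it needs. `executive_summary`, the action labels, and the tuple shape are hypothetical; the clean line follows the GREEN template.

```python
# Hypothetical labels for the mechanical actions allowed in the summary.
MECHANICAL = {"strike", "delete", "replace word", "replace phrase"}
CLEAN = (
    "No red flags identified under the playbook. "
    "Route for signature per standard process."
)


def executive_summary(issues: list[tuple[str, str, str]]) -> list[str]:
    """Each issue is an assumed (section, action, one-line edit) tuple."""
    if not issues:
        return [CLEAN]  # clean NDA rule: one line, nothing else
    lines = []
    for section, action, edit in issues:
        if action in MECHANICAL:
            lines.append(f"{edit} (Section {section})")
        else:
            # Complexity filter: the proposed edit is discarded, not shown.
            lines.append(f"Section {section} \u2014 route to Legal for review.")
    return lines
```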

## Detailed check reference

For each check below, the bucket (GREEN/YELLOW/RED) is determined by `~/.claude/plugins/config/claude-for-legal/commercial-legal/CLAUDE.md`. This skill lists the *categories* to check; it does not hardcode thresholds.

### Mutuality

Is the NDA mutual or one-way? Apply the team's position from `~/.claude/plugins/config/claude-for-legal/commercial-legal/CLAUDE.md`. If the playbook doesn't address one-way NDAs for this context, run the one-way questionnaire below and surface the result for a human.

**One-way NDA questionnaire**

When the NDA is unilateral (one party discloses, the other only receives), do not immediately flag RED or exit. Ask:

> A one-way NDA is appropriate in some situations. Before flagging this,
> let me ask a few quick questions:
>
> 1. In this relationship, are you the only party disclosing confidential
>    information? (i.e., the other side shares nothing back)
> 2. Is this for a limited, specific disclosure — for example, sharing
>    your technology with a vendor who will work on it, but not sharing
>    theirs with you?
> 3. Is this related to M&A, employment, or investment? (If yes, stop —
>    this skill is for commercial MNDAs only. Route to Legal.)

Use the answers plus the `~/.claude/plugins/config/claude-for-legal/commercial-legal/CLAUDE.md` position to decide GREEN/YELLOW/RED. If `~/.claude/plugins/config/claude-for-legal/commercial-legal/CLAUDE.md` doesn't take a position on this fact pattern, flag YELLOW and surface the questionnaire answers for the approver.
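
A minimal sketch of how the answers and the playbook combine, assuming the playbook's position can be keyed on the answers to questions 1 and 2. `one_way_outcome` and that keying are hypothetical, and the sample entry is a placeholder rather than a recommended position.

```python
def one_way_outcome(
    only_discloser: bool,          # question 1
    limited_disclosure: bool,      # question 2
    ma_employment_or_investment: bool,  # question 3
    positions: dict[tuple[bool, bool], str],
) -> str:
    """Hypothetical helper: resolve a one-way NDA from the questionnaire."""
    if ma_employment_or_investment:
        return "Route to Legal"  # out of scope; stop before any bucket
    # No playbook position for this fact pattern means YELLOW.
    return positions.get((only_discloser, limited_disclosure), "YELLOW")


# Placeholder entry, assumed for illustration only.
sample_positions = {(False, False): "RED"}
print(one_way_outcome(True, False, False, sample_positions))  # YELLOW
```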

### Definition of Confidential Information

Check scope (marked-only vs. everything-disclosed), marking requirements, and oral-disclosure confirmation windows. Apply the team's position from `~/.claude/plugins/config/claude-for-legal/commercial-legal/CLAUDE.md`. If the playbook is silent on any of these, ask.

### Carveouts

The five carveouts typically present in an NDA:

1. Information that is or becomes public (other than through breach)
2. Information the receiving party already had
3. Information independently developed without reference to the Confidential Information
4. Information received from a third party without restriction
5. Information required to be disclosed by law or court order (with notice to discloser where legally permitted)

Which carveouts the team requires, and how strictly, is a playbook question. Check `~/.claude/plugins/config/claude-for-legal/commercial-legal/CLAUDE.md` for the team's position on required carveouts, acceptable variations in wording, and what happens when one is missing.
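
The presence check is a comparison of three sets: the typical five, the ones found in the NDA, and the ones the playbook speaks to. A rough sketch follows; the short labels, `missing_carveouts`, and the `if_missing` mapping are hypothetical, and wording variations still need to be read.

```python
# Hypothetical short labels for the five carveouts listed above, in order.
TYPICAL = [
    "public", "prior possession", "independent development",
    "third party", "legally required",
]


def missing_carveouts(found: set[str], if_missing: dict[str, str]) -> dict[str, str]:
    """Map each absent carveout to the playbook's consequence.

    `if_missing` is an assumed playbook shape: carveout -> bucket when absent.
    """
    return {
        name: if_missing.get(name, "ask")  # playbook silent: ask the user
        for name in TYPICAL
        if name not in found
    }
```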

### Residuals

A residuals clause lets the receiving party use information retained in unaided memory. Whether this is acceptable — and under what conditions (e.g., narrow "unaided memory" wording vs. broader scope covering notes or copies) — is a playbook question. Apply `~/.claude/plugins/config/claude-for-legal/commercial-legal/CLAUDE.md`. If the playbook doesn't address residuals, ask.

### Term and survival

Check the initial term length, the post-term survival period for confidentiality obligations, and whether trade secrets are carved out with longer protection. Apply the team's position from `~/.claude/plugins/config/claude-for-legal/commercial-legal/CLAUDE.md`. If the playbook doesn't cover one of these, ask.
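
Term and survival interact, so the same two numbers can produce different protection periods depending on when the survival clock starts. A small worked sketch, assuming whole months and no early termination: `protection_months`, the clock labels, and the sample numbers are hypothetical and are not positions on acceptable lengths.

```python
def protection_months(term: int, survival: int, disclosed_at: int, clock: str) -> int:
    """Hypothetical helper: months of protection for a single disclosure.

    `disclosed_at` is months after the effective date. Assumes no early
    termination and ignores any separate trade-secret carveout.
    """
    if not 0 <= disclosed_at <= term:
        raise ValueError("disclosure falls outside the term")
    if clock == "from expiration":
        return (term - disclosed_at) + survival  # rest of term, then survival
    if clock == "from disclosure":
        return survival  # fixed period per disclosure
    raise ValueError("unrecognized survival clock")


# Illustrative numbers only: 24-month term, 36-month period, day-one disclosure.
print(protection_months(24, 36, 0, "from expiration"))  # 60
print(protection_months(24, 36, 0, "from disclosure"))  # 36
```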

### Restrictive covenants

Check for non-solicits (employee, customer), non-competes, exclusivity, and any restriction on who else the receiving party can engage with. Apply `~/.claude/plugins/config/claude-for-legal/commercial-legal/CLAUDE.md`. If the playbook is silent, ask — restrictive covenants are jurisdiction-sensitive and the team's posture matters.

### Attorneys' fees

Check for fee-shifting provisions and whether they are mutual, one-sided, or prevailing-party. Apply `~/.claude/plugins/config/claude-for-legal/commercial-legal/CLAUDE.md`. If the playbook is silent, ask.

### Backup and archival carveout

Check whether the destruction/return clause includes an exception for standard backup and archival retention systems. Apply the team's position from `~/.claude/plugins/config/claude-for-legal/commercial-legal/CLAUDE.md` — some teams require this carveout and will push to add it; others accept an NDA without it. If the playbook doesn't address this, ask.

### Governing law

Check the governing-law and venue terms against `~/.claude/plugins/config/claude-for-legal/commercial-legal/CLAUDE.md` → `## Playbook` → `Governing law and venue`.

## Counterparty context

**BigCo NDAs:** Fortune 500 counterparties generally won't negotiate NDAs. Calibrate: is the RED flag truly a deal-breaker, or is it "different from our form"? If the business relationship matters, the call is whether to accept their paper — escalate that decision, don't make it.

**Startup NDAs:** Startups will usually take our paper. If their NDA has issues, the fastest path is often "let's use ours" rather than redlining theirs.

## Integration: CLM

If a contract lifecycle management (CLM) system is connected:
- GREEN → offer to create the CLM record in the standard NDA workflow
- YELLOW → offer to create it with a note attached listing the flagged items
- RED → do not create a record; the lawyer decides what happens next
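
The mapping above can be sketched as a function that builds an offer for the user to accept. It calls no real CLM API; `clm_offer` and the returned fields are hypothetical.

```python
from typing import Optional


def clm_offer(connected: bool, bucket: str, flagged: list[str]) -> Optional[dict]:
    """Hypothetical helper: describe the record to offer, or None for no offer."""
    if not connected or bucket not in ("GREEN", "YELLOW"):
        return None  # RED (or anything unexpected) never creates a record
    # Assumed field names; YELLOW carries a note listing the flagged items.
    note = "Flagged items: " + "; ".join(flagged) if bucket == "YELLOW" else None
    return {"workflow": "standard NDA", "note": note}
```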

## What this skill does NOT do

- It does not negotiate. It sorts.
- It does not draft an NDA. If the answer is "use our paper," the user pulls our form from [CLM or document system].
- It does not make the call on YELLOW items. It surfaces them for a human.
- It does not state a position on any NDA term. Positions live in `~/.claude/plugins/config/claude-for-legal/commercial-legal/CLAUDE.md`.

## Closing action

Read `~/.claude/plugins/config/claude-for-legal/commercial-legal/CLAUDE.md` → `## NDA triage preferences` → `closing_action`.

If configured, append the closing action verbatim at the end of every
output. Example configurations (alternatives; a team sets only one):

```
closing_action: "Send the full text of this analysis along with a copy
of the NDA to Legal at legal@[yourcompany].com for final confirmation before
signing."

closing_action: "Submit to [CLM] using the standard NDA workflow.
Legal will confirm before routing for signature."

closing_action: "Forward this output and the NDA to your contracts
manager."
```

If `closing_action` is not configured in `~/.claude/plugins/config/claude-for-legal/commercial-legal/CLAUDE.md`, append:
"Route final NDA through your standard approval process."

The cold-start interview asks: "When someone finishes an NDA
triage, what do you want them to do with the output? I'll add that as
a standing instruction at the end of every review."
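
The lookup and fallback can be sketched as follows, assuming the value is stored as a double-quoted string (as in the example configurations) with no embedded double quotes. `closing_action` as a function is hypothetical; the section heading, key name, and default sentence come from this skill.

```python
import re

DEFAULT = "Route final NDA through your standard approval process."


def closing_action(config_text: str) -> str:
    """Hypothetical helper: return the configured text verbatim, else the default."""
    # Capture the section body up to the next level-2 heading or end of file.
    section = re.search(
        r"^## NDA triage preferences[ \t]*$(.*?)(?=^## |\Z)",
        config_text,
        re.MULTILINE | re.DOTALL,
    )
    if section:
        # Assumption: a double-quoted value, possibly spanning several lines.
        value = re.search(r'closing_action:\s*"([^"]*)"', section.group(1))
        if value and value.group(1).strip():
            return value.group(1)
    return DEFAULT
```

Scoping the search to the one section keeps a similarly named key elsewhere in the file from being picked up.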

## Close with the next-steps decision tree

End with the next-steps decision tree per CLAUDE.md `## Outputs`. Customize the options to what this skill just produced — the five default branches (draft the X, escalate, get more facts, watch and wait, something else) are a starting point, not a lock-in. The tree is the output; the lawyer picks.

