---
name: renewal-tracker
description: >
  Show contracts with cancel-by deadlines coming up and warn before notice windows
  close, working from a maintained renewal register. Use when the user asks "what's
  renewing soon", "what renewals are due", "did we miss a cancellation window", "add
  this to the renewal tracker", or on a scheduled basis. Receives handoffs from
  saas-msa-review and vendor-agreement-review.
argument-hint: "[--days N to change window | --missed for lapsed windows]"
---

# /renewal-tracker

Surfaces what's renewing and when you have to cancel by.

## Instructions

1. **Read `~/.claude/plugins/config/claude-for-legal/commercial-legal/renewal-register.yaml`** (the config directory — survives plugin updates).

2. **Default mode:** Mode 2, what's coming up in the next 90 days, grouped by urgency using half-open intervals so each deadline lands in exactly one band: 🔴 0–13 days, 🟠 14–44 days, 🟡 45–89 days. At the boundaries, day 14 is 🟠, day 45 is 🟡, and day 90 falls outside the default window.

3. **`--days N`:** Change the look-ahead window from 90 days to N days.

4. **`--missed`:** Mode 4 — cancel-by deadlines that passed without recorded cancellation.

5. **If the register is empty and the [CLM] is connected:** Offer Mode 3: scan the [CLM] for active agreements with renewal dates and bulk-load them into the register.

6. **Output includes recommended actions:** who to ping (the business owner on each register entry) and which contracts have uncapped pricing (get leverage before the window closes).
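
The mode selection in steps 2 to 5 can be sketched as below. This is a minimal illustration, not the skill's implementation: `pick_mode` and its return labels are hypothetical, and checking for an empty register before honoring `--missed` is an assumed precedence.

```python
import argparse


def pick_mode(argv, register_empty, clm_connected):
    """Hypothetical helper: return (mode label, look-ahead days or None)."""
    parser = argparse.ArgumentParser(prog="renewal-tracker")
    # The argument hint lists the two flags as alternatives, so reject both at once.
    flags = parser.add_mutually_exclusive_group()
    flags.add_argument("--days", type=int, default=90)
    flags.add_argument("--missed", action="store_true")
    args = parser.parse_args(argv)

    # Assumption: an empty register has nothing to report, so offer the bulk load first.
    if register_empty and clm_connected:
        return ("offer mode 3", None)
    if args.missed:
        return ("mode 4", None)
    return ("mode 2", args.days)
```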

## Examples

```
/commercial-legal:renewal-tracker
```

```
/commercial-legal:renewal-tracker --days 180
```

```
/commercial-legal:renewal-tracker --missed
```

---

## Purpose

Nobody reads a contract twice. The renewal date is extracted once, at review time, and then it lives somewhere — ideally somewhere that shouts at you 45 days before the cancel-by deadline, not 45 days after.

This skill maintains the renewal register and surfaces what's coming.

## The register

Lives at `~/.claude/plugins/config/claude-for-legal/commercial-legal/renewal-register.yaml` (the config directory — survives plugin updates). Each entry:

```yaml
- counterparty: "Acme SaaS Inc."
  agreement: "Acme Platform Subscription Agreement"
  signed_date: 2025-06-15
  initial_term_end: 2026-06-15
  current_term_end: 2026-06-15     # rolls forward after each auto-renewal; compute cancel_by_* from this
  renewal_mechanism: "auto-renew annual"
  notice_period_days: 60
  notice_method: "email"           # email / portal / certified mail / registered post / courier / per contract §X
  transit_buffer_days: 0           # 0 for electronic, 5 for domestic certified mail, 10 for international registered post — or per contract if specified
  cancel_by_calendar: 2026-04-16    # current_term_end minus notice_period_days
  cancel_by_effective: 2026-04-16   # rolled back to last business day if needed
  send_by_effective: 2026-04-16    # cancel_by_effective minus transit_buffer_days — the date you must SEND the notice
  cancel_by_roll_note: ""           # e.g., "rolled back from Sunday 2026-11-01; verify against contract's business-day definition"
  cancel_by_provenance: "[model calculation — verify against the notice clause]"
  price_on_renewal: "then-current list (uncapped)"
  annual_value: 48000
  business_owner: "jane@company.com"
  clm_id: "IC-12345"               # if connected
  docusign_envelope: "abc-123"     # if connected
  status: "active"                 # active | cancelled | renewed | lapsed
  notes: "Pricing uncapped — revisit before renewal. Alt vendors: X, Y."
```
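
The date fields depend on one another, so a hand-edited entry can drift out of sync. A minimal consistency check might look like this, assuming the YAML has already been loaded into a dict with its dates as `datetime.date` values. `check_entry` is a hypothetical name, and it checks weekends only, not holidays.

```python
from datetime import timedelta

VALID_STATUSES = {"active", "cancelled", "renewed", "lapsed"}


def check_entry(entry):
    """Hypothetical helper: return a list of problems (empty if none found)."""
    problems = []
    calendar_date = entry["cancel_by_calendar"]
    effective = entry["cancel_by_effective"]

    # Raw arithmetic must come from the CURRENT term, not the initial one.
    expected = entry["current_term_end"] - timedelta(days=entry["notice_period_days"])
    if calendar_date != expected:
        problems.append("cancel_by_calendar does not match current_term_end")
    if effective > calendar_date:
        problems.append("cancel_by_effective was rolled forward")
    if effective.weekday() >= 5:  # 5 = Saturday, 6 = Sunday
        problems.append("cancel_by_effective falls on a weekend")
    if effective != calendar_date and not entry["cancel_by_roll_note"]:
        problems.append("dates differ but cancel_by_roll_note is empty")

    # Sending earlier than required is safe; sending later is not.
    latest_send = effective - timedelta(days=entry["transit_buffer_days"])
    if entry["send_by_effective"] > latest_send:
        problems.append("send_by_effective ignores the transit buffer")
    if entry["status"] not in VALID_STATUSES:
        problems.append("unknown status")
    return problems
```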

**Notice transit time — alert off `send_by_effective`, not `cancel_by_effective`.** A 60-day window with a certified-mail requirement is really ~55 days. The tracker that alerts on the received-by date is the tracker that misses the deadline. Compute `send_by_effective = cancel_by_effective - transit_buffer_days` and fire alerts (the 🔴 / 🟠 / 🟡 urgency bands in Mode 2) off `send_by_effective`. Mode 2's urgency column shows `send_by_effective`; a detail column surfaces `cancel_by_effective`, `notice_method`, and `transit_buffer_days` so the reader can see the delta and challenge the buffer.
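
A minimal sketch of that subtraction, using the default buffers from the register comments. `send_by` and `DEFAULT_BUFFERS` are hypothetical names, the buffer is assumed to count calendar days, and the weekend flag on the result is an addition rather than a rule stated above.

```python
from datetime import date, timedelta

# Defaults from the register comments: electronic 0, domestic certified mail 5,
# international registered post 10. Courier has no stated default.
DEFAULT_BUFFERS = {"email": 0, "portal": 0, "certified mail": 5, "registered post": 10}


def send_by(cancel_by_effective, notice_method, contract_buffer=None):
    """Hypothetical helper: return (send-by date, True if it lands on a weekend)."""
    if contract_buffer is not None:
        buffer_days = contract_buffer  # a buffer stated in the contract wins
    elif notice_method in DEFAULT_BUFFERS:
        buffer_days = DEFAULT_BUFFERS[notice_method]
    else:
        raise ValueError(f"no default buffer for {notice_method!r}; ask for one")
    # Assumption: the buffer counts calendar days.
    result = cancel_by_effective - timedelta(days=buffer_days)
    return result, result.weekday() >= 5


print(send_by(date(2026, 4, 16), "certified mail"))
```

With the Acme dates and certified mail, the send-by date is Saturday 2026-04-11, 65 days before the term ends. Subtracting the buffer can land on a weekend even when `cancel_by_effective` is a business day, so that case is worth flagging.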

**Rolling renewals — the register that doesn't roll forward is the register that's right once.** Store `initial_term_end` for the record, but compute `cancel_by_*` from `current_term_end`. When a renewal fires (the cancel window passes and no notice was given), prompt:

> This contract auto-renewed on [date]. Update the register: new `current_term_end` is [date + renewal period], new `cancel_by_effective` is [computed], new `send_by_effective` is [computed]. Confirm?

Once the initial term ends, `initial_term_end` is stale and only `current_term_end` produces a correct cancel-by date.
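
One way to compute the values for that prompt, as a sketch under stated assumptions: the renewal is annual, the caller supplies the holiday set, and a 29 February term end rolls to 28 February. `propose_rollover` is a hypothetical name.

```python
from datetime import timedelta


def add_one_year(day):
    """Same calendar date next year."""
    try:
        return day.replace(year=day.year + 1)
    except ValueError:
        # Assumption: 29 February maps to 28 February; verify against the contract.
        return day.replace(year=day.year + 1, day=28)


def propose_rollover(entry, holidays=frozenset()):
    """Hypothetical helper: return proposed field values without editing the entry."""
    new_end = add_one_year(entry["current_term_end"])  # assumption: annual renewal
    calendar_date = new_end - timedelta(days=entry["notice_period_days"])

    # Step back past weekends and holidays to the prior business day.
    effective = calendar_date
    while effective.weekday() >= 5 or effective in holidays:
        effective -= timedelta(days=1)

    return {
        "current_term_end": new_end,
        "cancel_by_calendar": calendar_date,
        "cancel_by_effective": effective,
        "send_by_effective": effective - timedelta(days=entry["transit_buffer_days"]),
    }
```

Returning a proposal instead of editing the entry keeps the write behind the "Confirm?" step.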

## Business-day check on every cancel-by date

**The register's cancel-by date must be the last BUSINESS DAY on which notice
is effective, not the calendar date.** A calendar date that falls on a
weekend is the single most common way a renewal deadline gets missed. The
register catches it.

When you compute (or ingest) a cancel-by date:

1. **Compute the calendar date.** `cancel_by_calendar = initial_term_end − notice_period_days` (or whatever the clause specifies). This is the raw arithmetic.
2. **Roll back to a business day, keyed to governing law.** The contract's governing law determines which holidays count. US: federal holidays, plus the state's holidays if governing law is a state. England & Wales: bank holidays. Germany: Feiertage (these vary by Bundesland, so ask which). Canada: federal + provincial. Singapore: public holidays. If the date is a Saturday, a Sunday, or a holiday in the governing-law jurisdiction, step back one day and re-check until you reach a business day (a Sunday after a Friday holiday rolls to Thursday). Roll BACK, never forward: forward means notice arrives after the window closes. For non-US governing law, if you can't determine the holiday calendar, flag it: "Governing law is [X]; business-day roll-back uses US federal holidays as a placeholder. Verify against the [jurisdiction] holiday calendar before relying on the effective date."
3. **Check the contract's own day-counting rule.** Look for "business day," "received by," "deemed received," "5:00 p.m. [local time]," or a notice-method clause. If the contract defines "business day" or specifies receipt mechanics (certified mail, email with read receipt), that definition controls. Flag any mismatch between the default roll-back and the contract's own rule.
4. **Record BOTH dates in the register.** `cancel_by_calendar` is the raw arithmetic; `cancel_by_effective` is the last business day on which notice is effective; `cancel_by_roll_note` records why they differ (e.g., "rolled back from Sunday 2026-11-01; verify against contract's business-day definition"). Every computed `cancel_by_effective` carries a `cancel_by_provenance` tag of `[model calculation — verify against the notice clause]` so the verify flag travels with the date, not with the surrounding prose.
5. **Fire alerts off the EFFECTIVE date, not the calendar date.** Urgency bands (🔴 / 🟠 / 🟡 in Mode 2) use `cancel_by_effective`. Mode 2 output shows `cancel_by_effective` in the urgency column and surfaces `cancel_by_calendar` and `cancel_by_roll_note` in a detail column where the roll-back happened, so the reader can see it and challenge it.
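
Steps 1, 2, and 4 can be sketched as follows. This is a minimal version under stated assumptions: `compute_cancel_by` is a hypothetical name, the caller supplies the governing-law holiday set, and weekends are Saturday and Sunday. Step 3 is not modeled, because it requires reading the contract.

```python
from datetime import date, timedelta

# Same tag as the register schema; \u2014 is the dash inside it.
PROVENANCE = "[model calculation \u2014 verify against the notice clause]"


def compute_cancel_by(current_term_end, notice_period_days, holidays=frozenset()):
    """Hypothetical helper: return the cancel_by_* fields for one entry."""
    # Step 1: raw arithmetic.
    calendar_date = current_term_end - timedelta(days=notice_period_days)

    # Step 2: loop, because one step back can land on another non-business day.
    # Assumption: Saturday/Sunday weekend; holidays come from the caller.
    effective = calendar_date
    while effective.weekday() >= 5 or effective in holidays:
        effective -= timedelta(days=1)

    # Step 4: keep both dates and record why they differ.
    note = ""
    if effective != calendar_date:
        note = (
            f"rolled back from {calendar_date:%A} {calendar_date.isoformat()}; "
            "verify against contract's business-day definition"
        )
    return {
        "cancel_by_calendar": calendar_date,
        "cancel_by_effective": effective,
        "cancel_by_roll_note": note,
        "cancel_by_provenance": PROVENANCE,
    }


# Illustrative input: a term ending 2026-12-31 with 60 days' notice.
print(compute_cancel_by(date(2026, 12, 31), 60))
```

That input gives a calendar date of Sunday 2026-11-01 and an effective date of Friday 2026-10-30.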

A Mode 2 report that prints `cancel_by: 2026-11-01` (a Sunday) with no weekday and no warning shows a silently wrong deadline. The register is the place to catch it: once, at ingest, not later when the window has already closed.

## Modes

### Mode 1: Ingest a renewal (handoff from review)

When saas-msa-review or vendor-agreement-review finds a renewal clause, it hands off a record. Append it to the register. If the counterparty already has an entry, ask whether this is a replacement (renewed agreement) or an additional agreement.
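
A minimal sketch of that duplicate check, assuming the register is a list of dicts. `ingest` and the `choose_replaced` callback (standing in for the question to the user) are hypothetical, and marking the replaced entry `renewed` instead of deleting it is an assumption.

```python
def ingest(register, record, choose_replaced):
    """Hypothetical helper: append record, asking first if the counterparty exists.

    choose_replaced(existing, record) returns the entry being replaced,
    or None if the record is an additional agreement.
    """
    # Assumption: names match ignoring case and surrounding whitespace.
    name = record["counterparty"].strip().casefold()
    existing = [e for e in register if e["counterparty"].strip().casefold() == name]

    outcome = "new"
    if existing:
        replaced = choose_replaced(existing, record)
        if replaced is None:
            outcome = "additional"
        else:
            # Assumption: keep the old entry for history and flag it as superseded.
            replaced["status"] = "renewed"
            outcome = "replacement"
    register.append(record)
    return outcome
```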

### Mode 2: What's coming up

**Default lookback window:** next 90 days.

**Urgency bands are half-open intervals — a deadline lives in exactly one band.** Use days-until-cancel-by (`cancel_by_effective - today`). Day 14, 45, and 90 each belong to exactly one band, not two; an off-by-one here puts the most-urgent items into the less-urgent bucket.

- 🔴 **0–13 days** (cancel-by in less than 14 days — including today)
- 🟠 **14–44 days**
- 🟡 **45–89 days**
- (everything 90+ days is outside the default lookback window; include only if the user passed `--horizon` beyond 90)

```markdown
## Renewals — next 90 days

### 🔴 Cancel-by deadline in 0–13 days

| Counterparty | Cancel by | Renewal date | Annual $ | Owner | Notes |
|---|---|---|---|---|---|
| [name] | **[date]** | [date] | $[n] | [email] | [notes] |

### 🟠 Cancel-by deadline in 14–44 days

[same table]

### 🟡 Cancel-by deadline in 45–89 days

[same table]

---

**Recommended actions:**
- [ ] [Counterparty] — ping [business owner]: do we want to keep this?
- [ ] [Counterparty] — pricing is uncapped; get a quote from an alternative before we lose leverage
```
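
The banding behind this report can be sketched with strict `<` comparisons, keyed to `send_by_effective` per the notice-transit rule. `urgency_band` and the `"90+"` label are hypothetical. Two choices are assumptions: only `active` entries are reported, and an entry whose send-by date has passed stays 🔴 until its cancel-by date passes too.

```python
def urgency_band(entry, today, window=90):
    """Hypothetical helper: return the band for an entry, or None to omit it."""
    # Assumption: only active entries appear. Lapsed windows belong to Mode 4.
    if entry["status"] != "active" or entry["cancel_by_effective"] < today:
        return None

    days_left = (entry["send_by_effective"] - today).days
    if days_left >= window:
        return None  # outside the look-ahead window
    if days_left < 14:
        return "🔴"  # assumption: also covers a send-by date already passed
    if days_left < 45:
        return "🟠"
    if days_left < 90:
        return "🟡"
    return "90+"  # reachable only when the window exceeds 90 days
```

Without the second assumption, a contract past its send-by date but not yet past its cancel-by date would appear in neither Mode 2 nor Mode 4.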

If the register has more than ~10 renewals in the window, or any time the user asks: offer the dashboard (see CLAUDE.md `## Outputs → Dashboard offer for data-heavy outputs`). Shape the offer for this output — counts by urgency tier (🔴 / 🟠 / 🟡), a cancel-by timeline, and a sortable register with counterparty, renewal date, annual $, and owner.

### Mode 3: Scan the [CLM] / e-signature tool to populate the register

If MCPs are connected and the register is empty or stale:

1. Query the [CLM] for all agreements with status "Active" and a renewal date field.
2. Query DocuSign for envelopes completed in the last 24 months with "subscription" / "renewal" / "auto-renew" in their metadata.
3. For each hit, extract the renewal mechanics and add an entry to the register.
4. Flag any hit whose renewal date can't be determined from metadata; a human needs to read that contract.

This is a one-time bulk load. After that, ingest happens at review time.
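
The filtering and flagging in those steps can be sketched without the connectors, assuming both queries have already returned plain dicts. `triage` and every dict key are hypothetical and do not reflect the real [CLM] or DocuSign schemas. Approximating 24 months as 730 days and de-duplicating across the two sources are also assumptions.

```python
from datetime import timedelta

KEYWORDS = ("subscription", "renewal", "auto-renew")


def triage(clm_hits, envelopes, today):
    """Hypothetical helper: split hits into (ready to load, needs a human read)."""
    cutoff = today - timedelta(days=730)  # assumption: 24 months is about 730 days
    candidates = [h for h in clm_hits if h["status"] == "Active"]
    candidates += [
        e for e in envelopes
        if e["completed"] >= cutoff
        and any(word in e["metadata"].lower() for word in KEYWORDS)
    ]
    # Hits with a renewal date sort first, so de-duplication keeps the dated copy.
    candidates.sort(key=lambda hit: hit.get("renewal_date") is None)

    to_load, needs_human, seen = [], [], set()
    for hit in candidates:
        # Assumption: counterparty plus agreement name identifies one contract.
        key = (hit["counterparty"].casefold(), hit["agreement"].casefold())
        if key in seen:
            continue
        seen.add(key)
        if hit.get("renewal_date") is None:
            needs_human.append(hit)
        else:
            to_load.append(hit)
    return to_load, needs_human
```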

### Mode 4: Missed windows (the bad news report)

```markdown
## Missed cancellation windows

The following agreements had cancel-by deadlines that have passed and no
cancellation was recorded:

| Counterparty | Cancel-by was | Renewal date | Status |
|---|---|---|---|
| [name] | [date] | [date] | Will auto-renew on [date] |

**Options:**
- Negotiate late cancellation (rarely works but worth asking)
- Accept the renewal, mark next year's cancel-by now
- Check the agreement for any other termination rights (for convenience, for cause)
```
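
A minimal sketch of the filter behind this report. `missed_windows` is a hypothetical name, and two readings are assumptions: "no cancellation recorded" means `status` is still `active`, and the renewal date is `current_term_end`.

```python
def missed_windows(register, today):
    """Hypothetical helper: return (counterparty, cancel-by, renewal date, status) rows."""
    rows = []
    for entry in register:
        # Assumption: a still-active entry has no recorded cancellation.
        # A deadline of today is still open, so only strictly earlier dates count.
        if entry["status"] != "active" or entry["cancel_by_effective"] >= today:
            continue
        renews = entry["current_term_end"]  # assumption: renewal fires at term end
        verb = "Will auto-renew" if renews >= today else "Auto-renewed"
        rows.append((
            entry["counterparty"],
            entry["cancel_by_effective"],
            renews,
            f"{verb} on {renews.isoformat()}",
        ))
    return rows
```

An "Auto-renewed" row is also the cue to roll `current_term_end` forward.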

## Gate: accepting or declining a renewal

Tracking a renewal date is research. *Acting* on it — sending a notice of non-renewal, letting an auto-renewal fire, or countersigning a renewal form — is a consequential legal step.

**Before proceeding to accept or decline a renewal (including sending a non-renewal notice or letting an auto-renewal run past the cancel-by date):** Read `## Who's using this` in `~/.claude/plugins/config/claude-for-legal/commercial-legal/CLAUDE.md`. If the Role is Non-lawyer:

> This step has legal consequences (you're either committing to another term or terminating the relationship). Have you reviewed this with an attorney? If yes, proceed. If no, here's a brief to bring to them:
>
> [Generate a 1-page summary: counterparty, current term end and cancel-by date, renewal price mechanism, what happens if we do nothing, alternative vendors if we want to shop, and the three things to ask the attorney before the window closes.]
>
> If you need to find an attorney, solicitor, barrister, or other authorised legal professional: contact your professional regulator (state bar in the US, SRA/Bar Standards Board in England & Wales, Law Society in Scotland/NI/Ireland/Canada/Australia, or your jurisdiction's equivalent) for a referral service.

Do not proceed past this gate without an explicit yes.
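
The gate amounts to a fail-closed check, sketched here: `may_proceed` is a hypothetical helper, and `"Lawyer / legal professional"` is the lawyer role value from `## Who's using this`.

```python
def may_proceed(role, answer):
    """Hypothetical helper: True only when the renewal action may go ahead."""
    # The attorney-review question applies when the Role is Non-lawyer.
    if role == "Lawyer / legal professional":
        return True
    # Non-lawyer role: only an explicit "yes" opens the gate.
    return answer is not None and answer.strip().lower() == "yes"
```

Silence, "probably", and "go ahead" all leave the gate closed.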

## Integration: renewal-watcher agent

The renewal-watcher agent in this plugin runs this skill on a schedule (weekly by default) and posts the "coming up" report to the channel named in `~/.claude/plugins/config/claude-for-legal/commercial-legal/CLAUDE.md` → `## House style` → where work product goes. Mode 2 is the agent's primary output.

## What this skill does not do

- It does not cancel contracts. It tells you when to decide.
- It does not decide whether to renew. It surfaces the deadline and the business owner.
- It does not read contracts to find renewal dates — that happens at review time. If a contract is in the register without a renewal date, it was added manually and someone needs to fill in the gap.
