---
name: review-proposals
description: >
  Review and approve (or reject) pending playbook update proposals from the
  playbook-monitor agent and apply approved changes to the practice profile. Use
  when the playbook-monitor agent has surfaced proposals, when the user says
  "review playbook proposals" or "what playbook updates are pending", or when
  the user wants to step through deviation-driven playbook changes.
argument-hint: "[no arguments needed; works from the pending proposals file]"
---

# /review-proposals

Steps through pending playbook update proposals from the monitor agent and applies approved changes to `~/.claude/plugins/config/claude-for-legal/commercial-legal/CLAUDE.md`.

## Instructions

1. **Load the playbook-monitor agent** and run its Step 5 (the review and approval flow).

2. **If no proposals file exists** or it is empty: respond *"No pending proposals. Playbook is up to date."* Do not proceed further.

3. **Present proposals one at a time.** For each, show the full proposal block and offer four options: Accept, Reject, Edit, Defer.

4. **For Accept or Edit:** show the exact diff against `~/.claude/plugins/config/claude-for-legal/commercial-legal/CLAUDE.md` before writing. Apply the change only after the attorney explicitly confirms it.

5. **For Reject or Defer:** log the decision. Do not modify `~/.claude/plugins/config/claude-for-legal/commercial-legal/CLAUDE.md`.

6. **After all proposals are resolved:** show a summary of what changed, then archive the proposals file.
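
The decision logic in steps 2 through 6 can be sketched as a loop in which the playbook text changes only after a diff has been shown and confirmed. This is a minimal sketch, not the agent's actual implementation. The `Proposal` shape (a single find-and-replace), the `review_proposals` function, the `choose`, `edit`, and `confirm` callbacks, and the sample playbook text are all hypothetical. Reading and writing `CLAUDE.md` and archiving the proposals file are left to the caller.

```python
import difflib
from dataclasses import dataclass

NO_PROPOSALS = "No pending proposals. Playbook is up to date."
OPTIONS = ("Accept", "Reject", "Edit", "Defer")


@dataclass
class Proposal:
    """Hypothetical shape for this sketch: one find-and-replace."""
    title: str
    old_text: str
    new_text: str


def review_proposals(playbook, proposals, choose, edit, confirm):
    """Return (updated playbook text, decision log, summary message).

    The callbacks are hypothetical stand-ins for prompts to the attorney:
    choose(proposal) -> one of OPTIONS, edit(proposal) -> replacement text,
    confirm(diff) -> True only on explicit approval.
    """
    # Step 2: nothing to review, so stop immediately.
    if not proposals:
        return playbook, [], NO_PROPOSALS

    log = []  # entries are (title, choice, applied)
    for proposal in proposals:  # Step 3: one proposal at a time.
        choice = choose(proposal)
        if choice not in OPTIONS:
            raise ValueError(f"unknown option: {choice!r}")

        # Step 5: record the decision without touching the playbook.
        if choice in ("Reject", "Defer"):
            log.append((proposal.title, choice, False))
            continue

        # Step 4: build the candidate text, show the diff, and wait for approval.
        replacement = edit(proposal) if choice == "Edit" else proposal.new_text
        candidate = playbook.replace(proposal.old_text, replacement)
        diff = "".join(difflib.unified_diff(
            playbook.splitlines(keepends=True),
            candidate.splitlines(keepends=True),
            fromfile="CLAUDE.md",
            tofile="CLAUDE.md (proposed)",
        ))
        # Only apply after the attorney explicitly confirms.
        applied = bool(confirm(diff))
        if applied:
            playbook = candidate
        log.append((proposal.title, choice, applied))

    # Step 6: summarize what changed.
    applied_count = sum(1 for _, _, applied in log if applied)
    return playbook, log, f"{applied_count} of {len(log)} proposals applied."


# Hypothetical sample data, with scripted answers in place of real prompts.
sample_playbook = "Liability cap: 12 months of fees\nGoverning law: New York\n"
sample_proposals = [
    Proposal("Liability cap", "12 months", "24 months"),
    Proposal("Governing law", "New York", "Delaware"),
]
answers = {"Liability cap": "Accept", "Governing law": "Defer"}

updated, decisions, summary = review_proposals(
    sample_playbook,
    sample_proposals,
    choose=lambda p: answers[p.title],
    edit=lambda p: p.new_text,
    confirm=lambda diff: True,
)
print(summary)  # 1 of 2 proposals applied.
```

Choosing Accept or Edit is not enough to change the playbook: the separate `confirm` call is the only path to a modification. Each diff is computed against the text as it stands after earlier approvals, so the attorney sees exactly what would be written.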

## Examples

```
/commercial-legal:review-proposals
```

```
/commercial-legal:review-proposals
(runs automatically after playbook-monitor notifies you)
```
