---
name: review
description: >
  Review a vendor agreement, NDA, or SaaS subscription against your playbook.
  Identifies the agreement structure from titles, routes to the right review skill
  (vendor-agreement-review, nda-review, saas-msa-review), and integrates the output
  into a single memo. Use when the user says "review this contract", "check this
  MSA", "is this NDA okay", "look at this SaaS agreement", or attaches an inbound
  agreement for review.
argument-hint: '[file path | Drive link | [CLM ID] | paste text]'
---

# /review

Reviews an inbound agreement against the playbook in `~/.claude/plugins/config/claude-for-legal/commercial-legal/CLAUDE.md`. Identifies the agreement structure from titles, selects the appropriate skill(s), and, if `confirm_routing` is enabled, confirms the routing with the user before proceeding.

## Instructions

1. **Load `~/.claude/plugins/config/claude-for-legal/commercial-legal/CLAUDE.md`.** If it still contains placeholders, stop and prompt: "Run `/commercial-legal:cold-start-interview` first. I need to learn your playbook before I can review against it."

   Also read `~/.claude/plugins/config/claude-for-legal/commercial-legal/CLAUDE.md` → `## Review preferences` → `confirm_routing`. If the field is missing, treat it as `true`.

2. **Get the agreement:** Accept a file path, Drive link, [CLM ID], or pasted text. If none is provided, ask for one.

3. **Read the document structure, titles first.**

   Before reading the body, extract:
   - The main agreement title (e.g., "Master Services Agreement", "Non-Disclosure Agreement")
   - All exhibit, schedule, addendum, and attachment titles (e.g., "Exhibit A — Data Processing Addendum", "Schedule 1 — Subscription Order Form", "Annex B — Service Level Agreement")

   These titles are the routing signal. Do not rely on body keywords alone: a 40-page MSA with "confidential" throughout is not an NDA.

4. **Select the skill(s) based on document structure.**

   Map each identified document or section to a skill:

   | Document / section title contains | Skill |
   |---|---|
   | Non-Disclosure, NDA, Confidentiality Agreement (as the *main* agreement) | **nda-review** |
   | Master Services Agreement, Professional Services, Statement of Work, Consulting Agreement | **vendor-agreement-review** |
   | Subscription, SaaS, Cloud Services, Order Form with auto-renewal, Software License with recurring fees | **saas-msa-review** (overlay on vendor-agreement-review) |
   | Data Processing Addendum, DPA, Data Processing Agreement (as exhibit or standalone) | note for **vendor-agreement-review** → data protection section |
   | Service Level Agreement, SLA (as exhibit) | note for **saas-msa-review** → SLA section |

   Multiple skills may apply. Common combinations:
   - MSA + DPA exhibit → vendor-agreement-review, with DPA noted
   - SaaS subscription + Order Form + SLA exhibit → saas-msa-review (covers all three)
   - MSA + Order Form with auto-renewal → vendor-agreement-review + saas-msa-review overlay

   If the structure is still ambiguous after reading the titles (e.g., a document titled "Agreement" with no exhibits listed), read the first two pages of the body to resolve it, then stop reading and route.

5. **Confirm routing if enabled.**

   If `confirm_routing` is `true` in `~/.claude/plugins/config/claude-for-legal/commercial-legal/CLAUDE.md` (or the field is absent), show the user:

   ```
   I'm going to review this as: [agreement type(s)].

   Documents identified:
   - [Main agreement title] → [skill]
   - [Exhibit A title] → [how it will be handled]
   - [Exhibit B title] → [how it will be handled]

   Sound right? (yes / no — or tell me what I got wrong)
   ```

   Wait for confirmation before proceeding. If the user corrects the routing, apply their instruction and proceed.

   If `confirm_routing` is `false`, proceed without asking. Log the routing decision at the top of the review memo so the user can see what was applied.

6. **Run the skill(s).** Follow each skill's workflow fully. If multiple skills apply, run them in sequence and integrate their output into a single memo rather than one memo per skill.

7. **Check for escalations:** If any issue exceeds the reviewer's authority under the matrix in `~/.claude/plugins/config/claude-for-legal/commercial-legal/CLAUDE.md`, invoke **escalation-flagger** to route the issue and draft the ask.

8. **Offer follow-ups:**
   - Stakeholder summary for the business owner
   - Redline .docx with tracked changes
   - [CLM] record creation (if connected)
   - Renewal register entry (if auto-renewal is found)
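
The title-based routing in steps 3 and 4 can be sketched in code to make the table's precedence explicit. This is a minimal illustration, not how the skill runs: `route`, `Routing`, the regex patterns, the `recurring` argument (titles already known to auto-renew or carry recurring fees), and the run order are all assumptions. It also assumes a standalone DPA triggers vendor-agreement-review, and it returns saas-msa-review alone when no vendor title appears, matching the second combination in step 4.

```python
import re
from dataclasses import dataclass

# Hypothetical patterns transcribed from the step 4 table ("msa" added as a shorthand).
NDA = r"non-disclosure|\bnda\b|confidentiality agreement"
VENDOR = (r"master services agreement|\bmsa\b|professional services"
          r"|statement of work|consulting agreement")
SAAS = r"subscription|\bsaas\b|cloud services"
SAAS_IF_RECURRING = r"order form|software license"
DPA = r"data processing (addendum|agreement)|\bdpa\b"
SLA = r"service level agreement|\bsla\b"

# Assumption: the base vendor review runs before the SaaS overlay.
RUN_ORDER = ["nda-review", "vendor-agreement-review", "saas-msa-review"]


@dataclass
class Routing:
    skills: list[str]             # skills to run, in order
    notes: list[tuple[str, str]]  # (title, section that handles it)


def _has(pattern: str, title: str) -> bool:
    return re.search(pattern, title, re.IGNORECASE) is not None


def route(main_title, exhibit_titles=(), recurring=frozenset()) -> Routing:
    """Hypothetical helper. An empty skills list means the titles are ambiguous."""
    skills, notes = set(), []
    for index, title in enumerate([main_title, *exhibit_titles]):
        is_main = index == 0
        if _has(DPA, title):
            notes.append((title, "vendor-agreement-review: data protection section"))
            if is_main:  # assumption: a standalone DPA still needs its host skill
                skills.add("vendor-agreement-review")
            continue
        if not is_main and _has(SLA, title):
            notes.append((title, "saas-msa-review: SLA section"))
            continue
        # An NDA title only counts when it names the main agreement.
        if is_main and _has(NDA, title):
            skills.add("nda-review")
        # Vendor and SaaS are checked independently so one title can match both.
        if _has(VENDOR, title):
            skills.add("vendor-agreement-review")
        if _has(SAAS, title) or (title in recurring and _has(SAAS_IF_RECURRING, title)):
            skills.add("saas-msa-review")
    return Routing([s for s in RUN_ORDER if s in skills], notes)
```

A document titled only "Agreement" yields no skills, which is the case where step 4 says to read the first two pages of the body.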

## Configuring confirm_routing

Add to `~/.claude/plugins/config/claude-for-legal/commercial-legal/CLAUDE.md` → `## Review preferences`:

```markdown
## Review preferences

confirm_routing: true   # Set to false to skip routing confirmation and proceed automatically
```

The cold-start interview should ask about this preference. The default is `true` (confirmation on). As trust in the routing builds, the user can set it to `false`.
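
A minimal sketch of how this lookup could behave, assuming the field sits on its own line under the `## Review preferences` heading. The function name `read_confirm_routing` is hypothetical.

```python
import re


def read_confirm_routing(claude_md: str) -> bool:
    """Hypothetical helper: return the confirm_routing preference, defaulting to True."""
    # Capture everything from the heading up to the next "## " heading or end of file.
    section = re.search(
        r"^## Review preferences[ \t]*$(.*?)(?=^## |\Z)",
        claude_md,
        re.MULTILINE | re.DOTALL,
    )
    if section is None:
        return True  # no section, so the field is missing
    # Match only the value; a trailing "# ..." comment is ignored.
    field = re.search(
        r"^confirm_routing:[ \t]*(true|false)\b",
        section.group(1),
        re.MULTILINE | re.IGNORECASE,
    )
    # A missing field is treated as true.
    return field is None or field.group(1).lower() == "true"
```

An explicit `false` inside that section turns confirmation off, and a missing field leaves it on.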

## Examples

```
/commercial-legal:review vendor-msa.pdf
```

```
/commercial-legal:review https://drive.google.com/file/d/ABC123
```

```
/commercial-legal:review
[paste agreement text]
```
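
One way to tell these input forms apart is sketched here, for illustration only. `classify_input`, its return labels, and the file extensions are assumptions. The [CLM ID] format depends on the connected system, so it is left to a hypothetical `is_clm_id` callback.

```python
import re
from pathlib import PurePath

# Assumption: extensions treated as agreement files.
FILE_SUFFIXES = {".pdf", ".docx", ".doc", ".txt", ".md"}


def classify_input(arg: str, is_clm_id=lambda text: False) -> str:
    """Hypothetical helper: label the argument passed to the command."""
    text = arg.strip()
    if not text:
        return "ask"  # nothing provided, so ask the user for the agreement
    if "\n" in text:
        return "pasted-text"  # assumption: paths, links, and IDs are single-line
    if re.match(r"https://drive\.google\.com/", text):
        return "drive-link"
    if is_clm_id(text):  # format is supplied by the caller, not assumed here
        return "clm-id"
    if PurePath(text).suffix.lower() in FILE_SUFFIXES:
        return "file-path"
    return "pasted-text"
```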

## Output

A full review memo in the skill's format, with the routing decision logged at the top. The memo goes deviation by deviation, giving specific redline language and a named approver for each. Save it to the work-product location given in `~/.claude/plugins/config/claude-for-legal/commercial-legal/CLAUDE.md` → House style.
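
A rough sketch of that shape: routing first, then every skill's deviations merged into one memo. `Deviation`, `render_memo`, and the headings are hypothetical, and each skill's own memo format takes precedence. Rejecting a deviation with no approver is an assumption about how to enforce the named-approver requirement.

```python
from dataclasses import dataclass


@dataclass(frozen=True)
class Deviation:
    """Hypothetical record for one departure from the playbook."""
    clause: str
    issue: str
    redline: str
    approver: str


def render_memo(routing: list[str], findings: dict[str, list[Deviation]]) -> str:
    """Hypothetical helper: merge all skills' findings into a single memo."""
    # The routing decision is the first line of content under the title.
    lines = ["# Review memo", "", "Routing: " + " + ".join(routing), ""]
    for skill in routing:  # keep the order in which the skills ran
        for item in findings.get(skill, []):
            if not item.approver.strip():  # assumption: fail rather than omit the name
                raise ValueError(f"no named approver for {item.clause}")
            lines += [
                f"## {item.clause} ({skill})",
                f"- Deviation: {item.issue}",
                f"- Redline: {item.redline}",
                f"- Approver: {item.approver}",
                "",
            ]
    return "\n".join(lines)
```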
