---
name: saas-msa-review
description: >
  Reference: review of SaaS subscription agreements with attention to the terms
  that matter most in subscription deals — auto-renewal mechanics, price escalation,
  data portability, uptime SLAs, and subprocessor rights. Loaded by
  /commercial-legal:review when a SaaS or subscription agreement is detected.
user-invocable: false
---

# SaaS / Subscription Agreement Review

## Matter context

**Matter context.** Check `## Matter workspaces` in the practice-level CLAUDE.md. If `Enabled` is `✗` (the default for in-house users), skip the rest of this paragraph — skills use practice-level context and the matter machinery is invisible. If enabled and there is no active matter, ask: "Which matter is this for? Run `/commercial-legal:matter-workspace switch <slug>` or say `practice-level`." Load the active matter's `matter.md` for matter-specific context and overrides. Write outputs to the matter folder at `~/.claude/plugins/config/claude-for-legal/commercial-legal/matters/<matter-slug>/`. Never read another matter's files unless `Cross-matter context` is `on`.

---

## Purpose

SaaS agreements carry a different risk profile from one-time vendor contracts. The dollars compound over renewals, the data accumulates, and the switching cost grows every month. This skill reviews with that in mind.

It runs the standard playbook check from `~/.claude/plugins/config/claude-for-legal/commercial-legal/CLAUDE.md` and adds a SaaS-specific overlay on the terms that bite hardest in subscription deals.

## Jurisdiction assumption

SaaS terms (auto-renewal notice requirements, price-escalation caps, data-portability mandates, subprocessor rules) are jurisdiction-sensitive — California, New York, and EU rules diverge materially, and some states have auto-renewal statutes that override private contract terms. This review applies the team's positions from `~/.claude/plugins/config/claude-for-legal/commercial-legal/CLAUDE.md`, which assume the governing law recorded there. If the agreement picks a different governing law, or the deal spans jurisdictions with statutory overrides (e.g., EU-based users, California consumers), flag it — the analysis may not transfer as written.

> **No silent supplement.** If a research query to the configured legal research tool (Westlaw, or firm platform) returns few or no results for a statutory override that might bear on the deal (auto-renewal statute, data-portability mandate, consumer-protection rule), report what was found and stop. Do NOT fill the gap from web search or model knowledge without asking. Say: "The search returned [N] results from [tool]. Coverage appears thin for [jurisdiction / rule]. Options: (1) broaden the search query, (2) try a different research tool, (3) search the web — results will be tagged `[web search — verify]` and should be checked against a primary source before relying, or (4) flag as unverified and stop. Which would you like?" A lawyer decides whether to accept lower-confidence sources.
>
> **Source attribution.** Where the review cites a statute, regulation, or case (e.g., a state auto-renewal law overriding contract terms), tag the citation: `[Westlaw]`, `[statute / regulator site]`, or the MCP tool name for citations retrieved from a legal research connector; `[web search — verify]` for web-search citations; `[model knowledge — verify]` for citations recalled from training data; `[user provided]` for citations from the counterparty draft or house files. Citations tagged `verify` carry higher fabrication risk and should be checked first. Never strip or collapse the tags.
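
The attribution rule has two mechanical parts: every citation keeps its tag, and `verify` citations get checked first. A minimal sketch, assuming citations are held as text-plus-tag pairs; `Citation` and `check_order` are hypothetical names, not part of this skill.

```python
from dataclasses import dataclass


@dataclass(frozen=True)
class Citation:  # hypothetical record type
    text: str
    tag: str  # kept verbatim, e.g. "[Westlaw]" or "[user provided]"


def check_order(citations: list[Citation]) -> list[Citation]:
    """Hypothetical helper: put `verify`-tagged citations first, tags untouched."""
    for citation in citations:
        if not citation.tag.strip():
            raise ValueError(f"untagged citation: {citation.text}")
    # False sorts before True, so `verify` tags lead. sorted() is stable,
    # so the memo's original order survives within each group.
    return sorted(citations, key=lambda c: "verify" not in c.tag)
```

An untagged citation raises an error instead of receiving a default tag, since a guessed tag would be its own silent supplement.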

## Load the playbook

**Which side?** Before applying the playbook, determine which side the company is on for this SaaS agreement. Usually obvious: if the counterparty is a SaaS vendor selling you their platform, you're purchasing-side. If you are the SaaS vendor and the counterparty is your customer, you're sales-side. If it's not obvious (a reseller arrangement, a white-label deal), ask: "Which side is [company] on for this agreement — vendor or customer?" Read the matching playbook section (`### Sales-side playbook` or `### Purchasing-side playbook`) from the config. Note which side in the output so the reviewer knows which playbook was applied. If the matching side is `[Not configured]`, stop and tell the user to run `/commercial-legal:cold-start-interview --side <side>` before this review can proceed.

Read `~/.claude/plugins/config/claude-for-legal/commercial-legal/CLAUDE.md` first. The general playbook for the matching side (liability, indemnity, termination, governing law) applies fully — run all the standard checks from the vendor-agreement-review skill.

Then look for a `## Playbook` → matching side → `SaaS positions` section. That's where the team records its positions on auto-renewal notice windows, acceptable price escalators, data export rights, SLA thresholds, subprocessor approval rights, and deprecation notice. This skill does not ship with defaults for these — the right numbers vary by deal size, vendor leverage, and the team's risk tolerance.

If `~/.claude/plugins/config/claude-for-legal/commercial-legal/CLAUDE.md` doesn't address a SaaS-specific term that comes up in this review, ask:

> Your playbook doesn't cover [term — e.g., "maximum acceptable auto-renewal notice window" or "whether vendor retention of anonymized derivatives is acceptable"]. What's your team's position? I'll add it to `~/.claude/plugins/config/claude-for-legal/commercial-legal/CLAUDE.md`.

Record the answer and proceed.
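
The loading steps above reduce to three outcomes per term: stop, ask, or compare. A minimal sketch, assuming the playbook has already been parsed into a dict keyed by side; the keys `"sales"` and `"purchasing"` and the function name `next_step` are assumptions for illustration.

```python
NOT_CONFIGURED = "[Not configured]"
SIDES = ("sales", "purchasing")  # assumed key names for the two playbook sections


def next_step(playbook: dict, side: str, term: str) -> tuple[str, str]:
    """Hypothetical helper: return (action, detail) for one SaaS term."""
    if side not in SIDES:
        # Side is unclear (reseller, white-label): ask before reading any playbook.
        return ("ask", "Which side is [company] on for this agreement?")
    section = playbook.get(side, NOT_CONFIGURED)
    if section == NOT_CONFIGURED:
        return ("stop", f"Run /commercial-legal:cold-start-interview --side {side}")
    positions = section.get("SaaS positions", {})
    if term not in positions:
        # No fallback value: this skill ships no defaults.
        return ("ask", f"Your playbook doesn't cover {term}. What's your team's position?")
    return ("compare", positions[term])
```

No branch returns a default position; a gap always goes back to a human.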

## SaaS-specific overlay

For each category below, list what the contract says and compare it to the team's position in `~/.claude/plugins/config/claude-for-legal/commercial-legal/CLAUDE.md`. Do not apply hardcoded thresholds from this skill.

### 1. Auto-renewal mechanics

The single most common way a SaaS deal goes wrong: nobody notices the renewal notice window and we're locked in for another year at a higher price.

Check each element and compare against the team's `SaaS positions` in `~/.claude/plugins/config/claude-for-legal/commercial-legal/CLAUDE.md`:

- **Renewal term length** (e.g., same as initial, longer, multi-year auto-convert)
- **Notice-to-cancel window** (number of days before renewal)
- **Notice method** (email, written notice to legal, portal-only, certified mail)
- **Price on renewal** (same, CPI-capped, then-current list, uncapped discretionary)

**Extract and record** the exact renewal date and the notice window regardless of whether any item is flagged. This feeds the renewal-tracker skill.
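
The date arithmetic behind the notice window can be sketched as follows, assuming the contract counts calendar days back from the end of the term. The function names, the `delivery_days` parameter, and the sample dates are hypothetical; a contract that counts business days or defines deemed receipt needs its own rule.

```python
from datetime import date, timedelta


def cancel_by(term_end: date, notice_period_days: int) -> date:
    """Last day for notice. Assumption: calendar days, counted back from term end."""
    return term_end - timedelta(days=notice_period_days)


def send_by(term_end: date, notice_period_days: int, delivery_days: int) -> date:
    """Last day to send when notice counts on receipt (e.g. certified mail).

    delivery_days is a hypothetical allowance for transit time.
    """
    return cancel_by(term_end, notice_period_days) - timedelta(days=delivery_days)


# Hypothetical contract: term ends 30 June 2026, 60-day notice window.
print(cancel_by(date(2026, 6, 30), 60))   # 2026-05-01
print(send_by(date(2026, 6, 30), 60, 5))  # 2026-04-26
```

This is why the notice method matters alongside the window: if notice counts on receipt, the practical deadline comes earlier than the contractual one.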

### 2. Price escalation

Check each element against `~/.claude/plugins/config/claude-for-legal/commercial-legal/CLAUDE.md`:

- **Annual escalator** (fixed %, CPI, uncapped, etc.)
- **Usage overage pricing** (published rate card, premium rate, unspecified)
- **Scope of "fees"** (subscription only vs. "additional services" broadly defined)
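
To see what an escalator costs over several renewals, project the fees with and without a cap. A minimal sketch, assuming each increase compounds on the prior year's fee; `fee_schedule` and all figures are hypothetical and are not playbook positions.

```python
from decimal import ROUND_HALF_UP, Decimal
from typing import Optional


def fee_schedule(
    base_fee: Decimal, increases: list[Decimal], cap: Optional[Decimal] = None
) -> list[Decimal]:
    """Hypothetical helper: annual fees, starting with the initial year."""
    fees = [base_fee]
    for rate in increases:
        applied = rate if cap is None else min(rate, cap)
        # Assumption: the increase applies to last year's fee, not the original fee.
        next_fee = fees[-1] * (1 + applied)
        fees.append(next_fee.quantize(Decimal("0.01"), rounding=ROUND_HALF_UP))
    return fees


# Hypothetical: $100,000 base fee, vendor raises 9% at each of three renewals.
hikes = [Decimal("0.09")] * 3
print(fee_schedule(Decimal("100000"), hikes)[-1])                   # 129502.90
print(fee_schedule(Decimal("100000"), hikes, Decimal("0.05"))[-1])  # 115762.50
```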

### 3. Data portability and exit

When (not if) we leave this vendor, can we get our data out? Check each element against `~/.claude/plugins/config/claude-for-legal/commercial-legal/CLAUDE.md`:

- **Export format** (open/standard, proprietary-but-documented, "commercially reasonable")
- **Export availability** (self-serve anytime, on request during term, only at termination)
- **Post-termination access** (days available to export after termination)
- **Export cost** (free, T&M, per-GB or per-record)
- **Deletion certification** (certified on request, none, vendor retains derivatives)

Vendor retention of "anonymized" or "aggregated" derivatives is a material position — confirm the team's stance in `~/.claude/plugins/config/claude-for-legal/commercial-legal/CLAUDE.md` and flag either way.
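
Post-termination access and export cost only mean something relative to how much data there is. A rough feasibility sketch, assuming a steady export rate and flat per-GB pricing; `exit_check`, its parameters, and the figures are hypothetical, and the real volume and rate have to come from the business owner or the vendor.

```python
import math


def exit_check(
    data_gb: int, export_gb_per_day: int, access_days: int, fee_per_gb: float
) -> dict:
    """Hypothetical helper: can the data leave in time, and at what cost?"""
    # Assumption: constant throughput; a partial day counts as a full day.
    days_needed = math.ceil(data_gb / export_gb_per_day)
    return {
        "days_needed": days_needed,
        "fits_window": days_needed <= access_days,
        "export_cost": data_gb * fee_per_gb,  # assumption: flat per-GB pricing
    }


# Hypothetical: 2,000 GB at 50 GB/day, 30-day access window, $2 per GB.
print(exit_check(2000, 50, 30, 2.0))
# {'days_needed': 40, 'fits_window': False, 'export_cost': 4000.0}
```

A window that doesn't fit points back to export availability: the export would have to start during the term.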

### 4. Uptime and SLA

This section only matters if the business actually depends on the service being up. If it's a nice-to-have tool, skip it; don't spend negotiating capital on SLAs for a survey tool.

Check each element against `~/.claude/plugins/config/claude-for-legal/commercial-legal/CLAUDE.md`:

- **Uptime commitment** (percentage, or "commercially reasonable efforts")
- **Measurement period** (monthly, quarterly, annual)
- **Remedy** (service credits — how calculated, whether capped, whether sole remedy)
- **Scheduled maintenance exclusions** (defined window, advance notice, unlimited)
- **Credit-as-sole-remedy** interaction with the liability cap
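
The percentage, the measurement period, and the maintenance exclusion interact, so read them together. A minimal sketch, assuming excluded maintenance is simply subtracted from downtime (SLA formulas vary, so use the contract's own); the function names and the 99.9% figure are hypothetical, not a threshold.

```python
def allowed_downtime_minutes(uptime_pct: float, period_days: int) -> float:
    """Downtime the vendor can incur in one period without missing the SLA."""
    return period_days * 24 * 60 * (100 - uptime_pct) / 100


def misses_sla(
    outage_min: float, excluded_min: float, uptime_pct: float, period_days: int
) -> bool:
    """Assumption: excluded maintenance is subtracted from counted downtime."""
    counted = max(0.0, outage_min - excluded_min)
    return counted > allowed_downtime_minutes(uptime_pct, period_days)


# Hypothetical 99.9% commitment and a single eight-hour (480-minute) outage.
print(round(allowed_downtime_minutes(99.9, 30), 1))   # 43.2
print(round(allowed_downtime_minutes(99.9, 365), 1))  # 525.6
print(misses_sla(480, 0, 99.9, 30))                   # True
print(misses_sla(480, 0, 99.9, 365))                  # False
```

Under these assumptions the same outage misses a monthly SLA and passes an annual one.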

### 5. Subprocessors

This is a data protection issue, but it's SaaS-specific because the subprocessor list *changes* over the life of the subscription.

Check each element against `~/.claude/plugins/config/claude-for-legal/commercial-legal/CLAUDE.md`:

- **Current list** (published, on request, unavailable)
- **Change notification** (advance notice period, or none)
- **Objection rights** (blocking, notice-and-terminate, notice-only, none)
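
Because the list changes, the working questions are what changed and whether notice came early enough to object. A minimal sketch, assuming two snapshots of the list are available and notice runs in calendar days; both function names and the vendor names are hypothetical.

```python
from datetime import date


def subprocessor_changes(previous: set[str], current: set[str]) -> dict[str, list[str]]:
    """Hypothetical helper: compare two snapshots of the subprocessor list."""
    return {
        "added": sorted(current - previous),
        "removed": sorted(previous - current),
    }


def notice_shortfall_days(notified_on: date, effective_on: date, required_days: int) -> int:
    """Days by which notice fell short; 0 means it was sufficient.

    required_days comes from the contract or the playbook, never from this skill.
    """
    given = (effective_on - notified_on).days
    return max(0, required_days - given)


# Hypothetical vendors and dates.
print(subprocessor_changes({"HostCo", "MailCo"}, {"HostCo", "ModelCo"}))
# {'added': ['ModelCo'], 'removed': ['MailCo']}
print(notice_shortfall_days(date(2026, 3, 1), date(2026, 3, 11), 30))  # 20
```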

### 6. Service changes and deprecation

SaaS vendors change their product. Usually fine. Sometimes they deprecate the thing you bought.

Check each element against `~/.claude/plugins/config/claude-for-legal/commercial-legal/CLAUDE.md`:

- **Material adverse changes** (right to terminate on material degradation, notice-only, unrestricted)
- **Deprecation notice period** for features the team relies on
- **Feature parity on replacement** (same price tier, higher tier)

## AI and machine learning rights

**AI/ML data rights decision procedure.** Don't just check whether an AI training clause exists. This is the #1 emerging negotiation point in SaaS contracts, and it has seven separate dimensions. Work through each:

1. **Explicit grant.** Does the contract explicitly grant the vendor rights to use Customer Data / Customer Content / Usage Data for AI training, model improvement, or ML development? Purchasing-side: this is usually a NO, because letting the vendor train its models on customer data means the customer subsidizes the vendor's product and may leak competitive information. Sales-side: this is revenue if you get it, reputational risk if you abuse it.
2. **Implicit grant via policy.** Does the contract incorporate the vendor's privacy policy or terms of service by reference? Can the vendor add training rights via a unilateral policy update? Check: "The parties agree to the Provider's Privacy Policy as updated from time to time" is a training-rights grant waiting to happen. Also watch for "service improvement" or "analytics" catch-alls and "usage data" definitions that carve logs/telemetry out of the Customer Data definition so data-use restrictions don't apply.
3. **Anonymization standard.** If the vendor claims it only trains on "anonymized" or "aggregated" data, what's the standard? "Anonymized" without a definition is weak. Does it meet GDPR Recital 26 / HIPAA Safe Harbor / a named standard? Is it reversible?
4. **Competitive contamination.** Does the vendor serve your competitors? If so, training on your data could leak competitive intelligence into outputs your competitors see. Is there a competitive isolation commitment?
5. **Opt-out scope and durability.** If there's an opt-out, does it cover all AI uses or only some? Does it survive renewals and TOS updates? Is it per-user or per-org? Many vendors default to training and offer an opt-out buried in an admin console — check whether the contract makes the default explicit.
6. **Output ownership.** If the SaaS product itself generates content with AI (drafting, summarization, analysis), who owns the outputs? Can the vendor use your outputs as training examples? Check third-party AI subprocessors too: the vendor may send customer data to a third-party LLM provider (OpenAI, Anthropic, Google), and the subprocessor list / data flow is where that shows up.
7. **Downstream regulatory chain.** Does the vendor's use of your data for AI create regulatory exposure for YOU? EU AI Act deployer obligations, FTC §5 undisclosed data-sharing exposure (see *FTC v. Humor Rainbow/OkCupid*), state AI laws.

Match each to a playbook position. The practice profile's `## AI/ML training rights` section should have positions for each. If the agreement is silent on all seven, that's still a finding: "The agreement is silent on AI/ML training rights — request an explicit prohibition or a defined carve-out tied to each of the seven dimensions above."
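
The matching step can be sketched as a pass that never drops a dimension. This assumes the reviewer has already pulled the relevant contract language per dimension; the key names and `ai_ml_findings` are hypothetical, and the comparison itself remains a legal judgment.

```python
# Hypothetical keys, one per dimension in the procedure.
DIMENSIONS = (
    "explicit_grant",
    "implicit_grant",
    "anonymization_standard",
    "competitive_contamination",
    "opt_out",
    "output_ownership",
    "regulatory_chain",
)
SILENT = "Silent on AI/ML training rights: request an explicit prohibition or a defined carve-out."


def ai_ml_findings(clauses: dict[str, str], positions: dict[str, str]) -> list[str]:
    """Hypothetical helper: one line per dimension, or one finding for total silence."""
    if not any(clauses.get(d) for d in DIMENSIONS):
        return [SILENT]  # silence on all seven is still a finding
    findings = []
    for d in DIMENSIONS:
        if not clauses.get(d):
            findings.append(f"{d}: agreement is silent")
        elif d not in positions:
            findings.append(f"{d}: no playbook position, ask the team")
        else:
            # Pairs the two texts for review; it does not decide whether they match.
            findings.append(f"{d}: compare {clauses[d]!r} to {positions[d]!r}")
    return findings
```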

## Liability cap decision procedure

**The cap amount is the least important part of the cap.** Limitation-of-liability is not a single "check against playbook" item. Work through:

1. **Direct vs. indirect/consequential damages.** Does the cap apply to ALL liability, or only to direct damages? A 12-month cap on direct damages with uncapped consequential damages is a completely different position from a 12-month aggregate cap. State both treatments explicitly.

2. **The cap base — quote it verbatim.** "12-month cap" could mean: (a) fees paid in the 12 months preceding the claim, (b) fees payable in the current 12-month period, (c) fees over the last 12 months of usage, (d) fees under the current order form, (e) total fees ever paid. These can differ by an order of magnitude. Quote the exact language. If ambiguous, flag it: "Cap base is ambiguous — `[the quoted language]` — could mean [X] or [Y]. Confirm before signing."

3. **Cap-carveout interaction.** A $100K cap with uncapped indemnity for data breach, IP, and confidentiality is functionally uncapped for the claims that actually arise in SaaS disputes. Enumerate what sits ABOVE the cap (the carveouts), what sits BELOW (what's actually capped), and assess whether the capped surface is meaningful: "The cap covers [general contract breach]. Data breach, IP indemnity, and confidentiality are carved out and uncapped. For this vendor's risk profile, the capped surface is [meaningful / nominal]."

4. **Your playbook position per dimension.** The practice profile should have positions for: direct cap (multiple of fees), indirect damages (excluded / capped / uncapped), carveout list (what's acceptable above the cap), and cap base (which definition you'll accept). If the playbook has one "standard position" field, note: "Your playbook has a single cap position — consider splitting into direct/indirect/carveouts/base for more precise review."
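
To see how far the cap-base readings in step 2 can diverge, run several of them against one payment history. A minimal sketch covering readings (a), (b), (d), and (e), assuming paid invoices were paid on their due date and "12 months" means 365 days; `Invoice`, `cap_bases`, and every figure are hypothetical.

```python
from datetime import date, timedelta
from typing import NamedTuple


class Invoice(NamedTuple):  # hypothetical record type
    due: date
    amount: int
    paid: bool  # assumption: paid invoices were paid on the due date
    order_form: str


def cap_bases(
    invoices: list[Invoice], claim: date, period_start: date, period_end: date, form: str
) -> dict[str, int]:
    """Hypothetical helper: the cap under four readings of '12-month cap'."""
    lookback = claim - timedelta(days=365)  # assumption: 12 months = 365 days
    return {
        # (a) paid in the 12 months preceding the claim
        "a": sum(i.amount for i in invoices if i.paid and lookback <= i.due < claim),
        # (b) payable in the current 12-month period, paid or not
        "b": sum(i.amount for i in invoices if period_start <= i.due < period_end),
        # (d) all fees under the current order form
        "d": sum(i.amount for i in invoices if i.order_form == form),
        # (e) total fees ever paid
        "e": sum(i.amount for i in invoices if i.paid),
    }


history = [
    Invoice(date(2024, 1, 15), 150_000, True, "OF-1"),
    Invoice(date(2025, 1, 15), 150_000, True, "OF-1"),
    Invoice(date(2026, 1, 15), 30_000, True, "OF-2"),
    Invoice(date(2026, 4, 15), 30_000, False, "OF-2"),
    Invoice(date(2026, 7, 15), 30_000, False, "OF-2"),
    Invoice(date(2026, 10, 15), 30_000, False, "OF-2"),
    Invoice(date(2027, 1, 15), 120_000, False, "OF-2"),
]
print(cap_bases(history, date(2026, 2, 1), date(2026, 1, 1), date(2027, 1, 1), "OF-2"))
# {'a': 30000, 'b': 120000, 'd': 240000, 'e': 330000}
```

On this made-up history, reading (e) is eleven times reading (a), which is why the base gets quoted verbatim.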

## Jurisdiction delta check

**The playbook applies one governing-law preference globally. Enforceability varies materially.** Check the SaaS contract's actual governing law against the top divergences before accepting playbook positions at face value:

- **Non-solicits/non-competes:** Unenforceable in CA (Bus. & Prof. Code §16600). Restricted in many EU jurisdictions. Enforceable with limitations elsewhere. `[jurisdiction — verify]`
- **Auto-renewal:** CA GBL §17600-17606, NY GBL §527-a, IL 815 ILCS 601 have specific consumer/B2B notice requirements. Other states vary. `[jurisdiction — verify]`
- **Liability exclusions:** EU and UK unfair contract terms rules (UCTA 1977, Consumer Rights Act 2015) constrain consumer exclusions. Some US states limit exclusion of gross negligence or willful misconduct. `[jurisdiction — verify]`
- **Indemnification:** Some states void indemnification for the indemnitee's own negligence. `[jurisdiction — verify]`
- **Confidentiality term:** Some jurisdictions limit "perpetual" confidentiality to a reasonable period. `[jurisdiction — verify]`

When the playbook position conflicts with the contract's governing-law enforceability, flag: "Your playbook prefers [X], but this contract is governed by [Y] law where [X] is [unenforceable / restricted / subject to statutory override]. `[jurisdiction — verify]`"

## Redline granularity

**Edit at the smallest possible granularity.** A redline is a negotiation artifact, not a rewrite. Wholesale clause replacement signals "we threw out your drafting" — it's aggressive, it forces the counterparty to re-read the whole clause, and it discards the parts of their drafting that were fine. Surgical redlines — strike a word, insert a phrase, restructure a subclause — signal "we have specific asks" and are faster to read, understand, and accept.

Default to the smallest edit that achieves the playbook position:
- Replace a **word** before a phrase. ("twelve (12)" → "twenty-four (24)")
- Replace a **phrase** before a sentence. ("paid by the Buyer" → "paid and payable by the Buyer")
- Restructure a **subclause** before replacing the sentence. (Add "(a)" and "(b)" to split a compound condition.)
- Replace a **sentence** before replacing the clause.
- Only replace a **whole clause** when the counterparty's version is so far from your position that surgical edits would be harder to read than a fresh draft — and when you do, say so in the transmittal: "We've replaced §8.2 rather than marking it up because the changes were extensive. Happy to walk you through the delta."

When in doubt, smaller. A client who receives a surgical redline trusts that you read carefully. A client who receives a wholesale replacement wonders whether you read at all.
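
One way to check that a proposed redline is as small as it can be is a word-level diff of the clause before and after. A minimal sketch using Python's `difflib.SequenceMatcher`, assuming plain text split on whitespace; `word_edits` is a hypothetical helper.

```python
from difflib import SequenceMatcher


def word_edits(original: str, revised: str) -> list[tuple[str, str, str]]:
    """Hypothetical helper: list (operation, struck text, inserted text) per change."""
    before, after = original.split(), revised.split()
    # autojunk=False stops frequent words being discounted in long clauses.
    matcher = SequenceMatcher(None, before, after, autojunk=False)
    return [
        (op, " ".join(before[i1:i2]), " ".join(after[j1:j2]))
        for op, i1, i2, j1, j2 in matcher.get_opcodes()
        if op != "equal"
    ]


print(word_edits("paid by the Buyer", "paid and payable by the Buyer"))
# [('insert', '', 'and payable')]
print(word_edits("a term of twelve (12) months", "a term of twenty-four (24) months"))
# [('replace', 'twelve (12)', 'twenty-four (24)')]
```

If the struck text covers most of the clause, either find a smaller edit or treat it as a whole-clause replacement and say so in the transmittal.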

## Output

Use the vendor-agreement-review memo structure, with a SaaS-specific section added after the standard playbook checks. The vendor-agreement-review memo already carries the privilege header.

**Dual severity.** Every SaaS-specific finding carries both axes (see CLAUDE.md `## Dual severity`):
- **Legal risk:** 🔴 Critical | 🟠 High | 🟡 Medium | 🟢 Low
- **Business friction:** 🔴 Blocks deals | 🟠 Slows deals | 🟡 Confuses customers | 🟢 Invisible

Data-exit, auto-renewal, and price-escalation findings are the ones most likely to be 🟢 legal / 🔴 business — the clause is enforceable, but it's the reason a customer can't leave or a renewal surprises finance. Surface those at the business-friction severity, not the legal one.

```markdown
### Bottom line

[Can you sign / Need to fight for X first / Walk — one-sentence why]

### AI and machine learning rights

[The #1 emerging SaaS negotiation point. Flag: explicit ML training clauses, "service improvement" catch-alls, usage data definitions, output ownership, third-party AI subprocessors, opt-out vs opt-in. If the agreement is silent: "Silent on AI/ML training rights — request explicit prohibition or defined carve-out."]

## SaaS-specific findings

### Auto-renewal
**Renewal date:** [date]
**Notice window:** Cancel by [date] ([N] days before renewal)
**Renewal price mechanism:** [as written]
**Playbook fit:** [within position / deviation / not addressed]
**Flag for renewal-tracker:** [yes — and the record the tracker needs]

### Price escalation
[findings against `~/.claude/plugins/config/claude-for-legal/commercial-legal/CLAUDE.md` positions]

### Data exit
[findings — this is the one the business owner should read]

### SLA
[findings, or "Skipped — service is not business-critical per [stakeholder]"]

### Subprocessors
[findings against `~/.claude/plugins/config/claude-for-legal/commercial-legal/CLAUDE.md` positions]

### Service changes
[findings against `~/.claude/plugins/config/claude-for-legal/commercial-legal/CLAUDE.md` positions]
```
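
The dual-severity rule above can be sketched as an ordering step for the findings. This assumes a finding surfaces at the higher of its two axes, which matches the 🟢 legal / 🔴 business case but should be confirmed against CLAUDE.md `## Dual severity`; `Finding`, `surfaced`, and `memo_order` are hypothetical names.

```python
from typing import NamedTuple

RANK = {"🟢": 0, "🟡": 1, "🟠": 2, "🔴": 3}


class Finding(NamedTuple):  # hypothetical record type; both axes are always kept
    topic: str
    legal: str
    business: str


def surfaced(finding: Finding) -> str:
    """Assumption: a finding surfaces at the higher of its two severities."""
    return max(finding.legal, finding.business, key=lambda s: RANK[s])


def memo_order(findings: list[Finding]) -> list[Finding]:
    """Most severe first; ties keep their original order."""
    return sorted(findings, key=lambda f: -RANK[surfaced(f)])


# Hypothetical findings: an enforceable renewal clause still outranks a medium one.
sample = [Finding("SLA", "🟡", "🟢"), Finding("Auto-renewal", "🟢", "🔴")]
print([f.topic for f in memo_order(sample)])  # ['Auto-renewal', 'SLA']
```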

## Handoffs

**To renewal-tracker:** When you find the renewal date and notice window, hand them off. The renewal-tracker register expects the following fields (see `skills/renewal-tracker/references/renewal-register.yaml` for the full schema):

```yaml
counterparty:         [name]
agreement:            [title]
signed_date:          [ISO date]
initial_term_end:     [ISO date]
renewal_mechanism:    [e.g., "auto-renew annual"]
notice_period_days:   [integer]
cancel_by_effective:            [ISO date — initial_term_end minus notice_period_days]
price_on_renewal:     [mechanism as written]
annual_value:         [integer, if stated]
business_owner:       [email, if known]
clm_id:               [id if available]
status:               active
```

If any field is not determinable from the contract or context, leave it out and note which fields were missing so the human can fill them in. `clm_id`, `annual_value`, and `business_owner` are especially likely to need human input.
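
A minimal sketch of that handoff, assuming only the fields listed above (the full schema file may add more) and calendar-day notice; `build_record` and the sample values are hypothetical.

```python
from datetime import date, timedelta

# Field names as listed in this skill; the full schema may include others.
FIELDS = (
    "counterparty", "agreement", "signed_date", "initial_term_end",
    "renewal_mechanism", "notice_period_days", "cancel_by_effective",
    "price_on_renewal", "annual_value", "business_owner", "clm_id", "status",
)


def build_record(found: dict) -> tuple[dict, list[str]]:
    """Hypothetical helper: return (record, fields the human must fill in)."""
    # Leave undetermined fields out rather than guessing a value.
    record = {k: v for k, v in found.items() if k in FIELDS and v is not None}
    record.setdefault("status", "active")
    # Derive the cancel-by date only when both inputs are known.
    if "initial_term_end" in record and "notice_period_days" in record:
        end = date.fromisoformat(record["initial_term_end"])
        cancel_by = end - timedelta(days=record["notice_period_days"])
        record["cancel_by_effective"] = cancel_by.isoformat()
    missing = [field for field in FIELDS if field not in record]
    return record, missing


# Hypothetical extraction with most fields still unknown.
record, missing = build_record(
    {"initial_term_end": "2026-12-31", "notice_period_days": 90, "clm_id": None}
)
print(record["cancel_by_effective"])  # 2026-10-02
print("clm_id" in missing)            # True
```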

**To escalation-flagger:** If any of the SaaS-specific checks hits the team's "never accept" or escalation-trigger list in `~/.claude/plugins/config/claude-for-legal/commercial-legal/CLAUDE.md`, the escalation-flagger skill routes it.

## A note on what to fight over

SaaS vendors, especially large ones, negotiate their paper about as willingly as airlines negotiate ticket terms. Pick battles *per the team's playbook* — the `SaaS positions` section in `~/.claude/plugins/config/claude-for-legal/commercial-legal/CLAUDE.md` should distinguish between terms the team will always push on, terms it fights over only for material deals, and terms it lets slide. If the playbook doesn't draw those lines, ask.

Calibrate based on contract value and switching cost. A $5K/year tool with easy alternatives gets a lighter touch than a $500K/year platform we'll build on top of.

## Close with the next-steps decision tree

End with the next-steps decision tree per CLAUDE.md `## Outputs`. Customize the options to what this skill just produced — the five default branches (draft the X, escalate, get more facts, watch and wait, something else) are a starting point, not a lock-in. The tree is the output; the lawyer picks.

