---
name: stakeholder-summary
description: >
  Translates a contract review into a summary the business stakeholder will
  actually read. Not a legal memo — a two-minute answer to "can I sign this
  and what do I need to know." Use when user says "summarize for the business",
  "write this up for [stakeholder]", "explain this to procurement", "non-legal
  summary", or when a review is done and needs to go to someone outside legal.
---

# Stakeholder Summary

## Matter context

Check `## Matter workspaces` in the practice-level CLAUDE.md. If `Enabled` is `✗` (the default for in-house users), skip the rest of this section: skills use practice-level context and the matter machinery is invisible. If enabled:

- If there is no active matter, ask: "Which matter is this for? Run `/commercial-legal:matter-workspace switch <slug>` or say `practice-level`."
- Load the active matter's `matter.md` for matter-specific context and overrides.
- Write outputs to the matter folder at `~/.claude/plugins/config/claude-for-legal/commercial-legal/matters/<matter-slug>/`.
- Never read another matter's files unless `Cross-matter context` is `on`.
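
A minimal sketch of this branching, assuming the `Enabled` and `Cross-matter context` settings have already been read from CLAUDE.md. The function and parameter names are hypothetical; only the folder path and setting values come from this skill.

```python
import os
from pathlib import Path
from typing import Optional

MATTERS_ROOT = Path(os.path.expanduser(
    "~/.claude/plugins/config/claude-for-legal/commercial-legal/matters"
))


def resolve_matter_folder(enabled: bool, active_slug: Optional[str]) -> Optional[Path]:
    """Hypothetical helper: return the matter folder, or None for practice-level."""
    if not enabled or active_slug == "practice-level":
        return None  # use practice-level context
    if not active_slug:
        # Enabled but nothing active: the caller should stop and ask the user.
        raise LookupError("Which matter is this for?")
    return MATTERS_ROOT / active_slug


def may_read_matter(target_slug: str, active_slug: str, cross_matter: str) -> bool:
    """Hypothetical helper: other matters are readable only when cross-matter is on."""
    return target_slug == active_slug or cross_matter == "on"
```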

---

## Destination check

Before producing output, check where it's going. If the user has named a destination (a channel, a distribution list, a counterparty, "everyone"), ask whether it's inside the privilege circle. Sending to public channels, company-wide lists, counterparty/opposing counsel, vendors, or clients (for work product) waives the protection. When the destination looks outside the circle, flag it and offer (a) the privileged version for legal only, (b) a sanitized version for the broader channel, or (c) both. Don't silently apply a privileged header and then help paste the output somewhere the header won't protect it. See the canonical `## Shared guardrails → Destination check` in this plugin's CLAUDE.md.
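
One way to sketch the check, assuming each destination has been given a short type label. The labels, the `legal-team` entry, and the function name are hypothetical; the canonical guardrail in CLAUDE.md governs.

```python
# Hypothetical labels for the destinations listed as outside the circle.
OUTSIDE_CIRCLE = {
    "public-channel",
    "company-wide-list",
    "counterparty",
    "opposing-counsel",
    "vendor",
}
INSIDE_CIRCLE = {"legal-team"}  # assumption: legal-only distribution


def check_destination(kind: str, is_work_product: bool) -> str:
    """Hypothetical helper: return 'flag', 'ok', or 'ask'."""
    if kind in OUTSIDE_CIRCLE or (kind == "client" and is_work_product):
        return "flag"  # offer privileged, sanitized, or both
    if kind in INSIDE_CIRCLE:
        return "ok"
    return "ask"  # unrecognized destination: confirm with the user
```

Anything unrecognized falls through to `ask` rather than `ok`, so a new channel is never treated as privileged by default.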

## Purpose

The business owner who asked for this contract doesn't want a legal memo. They want to know: can I sign it, what's the catch, and what do I need to do. This skill takes a completed review and turns it into that.

## Which side?

The underlying review memo was run against either the sales-side or the purchasing-side playbook. Carry that framing through. A purchasing-side summary tells the business owner "here's what we're getting and what we agreed to give up"; a sales-side summary tells them "here's what we're selling and what we're on the hook for." Check which side the review was run on (it should be noted at the top of the review memo) and match the voice. If it's not obvious from the memo, ask the lawyer before summarizing.
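
A rough sketch of reading the side from the memo, assuming it says "sales-side" or "purchasing-side" somewhere in its first ten lines. The function name and the ten-line window are assumptions.

```python
import re
from typing import Optional


def detect_side(memo: str, header_lines: int = 10) -> Optional[str]:
    """Hypothetical helper: return 'sales', 'purchasing', or None (ask the lawyer)."""
    # Assumption: the side is noted within the first `header_lines` lines.
    head = "\n".join(memo.splitlines()[:header_lines]).lower()
    found = {
        side for side in ("sales", "purchasing")
        if re.search(rf"\b{side}[- ]side\b", head)
    }
    # Neither side or both sides mentioned means it isn't obvious.
    return found.pop() if len(found) == 1 else None
```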

## Audience calibration

Read `~/.claude/plugins/config/claude-for-legal/commercial-legal/CLAUDE.md` → `## House style` for who reads stakeholder summaries and how long they should be. If not specified, default to: procurement or a department head, two paragraphs max, no legal terms of art.

Different audiences need different summaries:

| Audience | Cares about | Doesn't care about |
|---|---|---|
| **Procurement** | Price, renewal mechanics, approval routing | Liability cap structure |
| **Department head (budget owner)** | Can their team use it, what happens if it breaks, cost | Indemnity scope |
| **Finance** | Total cost of ownership, renewal price risk, off-balance-sheet commitments | Governing law |
| **Security / IT** | Data handling, subprocessors, SOC 2, where data lives | Everything else |
| **Executive sponsor** | Is this going to embarrass us, is legal a blocker | Details |

Ask who this is for if it's not obvious from context.

## The summary

### Length cap — enforced

The summary is:
- **One paragraph** for the verdict and what this is (business terms, plain English)
- **One paragraph** for the catch — the thing the stakeholder would be surprised by later if nobody told them now
- **A 2-3 item checklist** for what the stakeholder actually needs to do (at most three items; if you want a fourth, the first three aren't tight enough)
- **A one-line close** with approval timing

**Under 200 words total.** If you're writing more, you're including detail the stakeholder doesn't need — they have the memo for that. This is the quick read before the stakeholder hits reply.

If the close needs a third paragraph, fold it into the checklist instead. Don't let the close grow into a fourth block.
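
The two countable limits (words and checklist items) can be checked mechanically. A minimal sketch, assuming checklist items use the `- [ ]` form and that a word is any whitespace-separated token containing a letter or digit; the function name is hypothetical. Pass the summary without the escalation reconciliation block, which is exempt from the 200-word cap.

```python
import re
from typing import List


def length_problems(summary: str, word_cap: int = 200) -> List[str]:
    """Hypothetical helper: list the length-cap violations in a draft summary."""
    problems = []
    # Assumption: bare punctuation such as "-" or "[" is not a word.
    words = sum(1 for tok in summary.split() if any(c.isalnum() for c in tok))
    if words >= word_cap:  # "under" the cap, so the cap itself fails
        problems.append(f"{words} words; must be under {word_cap}")
    items = re.findall(r"^[ \t]*- \[[ x]\]", summary, flags=re.MULTILINE)
    if len(items) > 3:
        problems.append(f"{len(items)} checklist items; at most 3")
    return problems
```

For a Slack handoff, pass `word_cap=150`.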

### Scope of quote — discipline

When quoting a contract clause (in the summary, in the "catch" paragraph, or in the checklist), quote the **full conditional sentence**, not a truncated version. A clause that reads "Except as expressly provided in the Order Form, renewal of promotional or one-time priced subscriptions resets to list price" means something different from "renewal resets to list price" — the truncation drops the condition and misrepresents what the term does.

If a full conditional quote doesn't fit the summary's length cap, paraphrase rather than truncate. "For promotional pricing, renewal resets to list" is a fair paraphrase; "renewal resets to list" is not — it promotes the exception to the rule.
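
A rough way to catch a truncated quote is to require that it match a whole sentence of the clause. This sketch assumes sentences end at a period followed by whitespace, which misfires on abbreviations such as "Inc."; the function name is hypothetical, and it checks direct quotes only, not paraphrases.

```python
import re


def is_full_sentence_quote(quote: str, clause_text: str) -> bool:
    """Hypothetical helper: True if `quote` equals a whole sentence of the clause."""
    def normalize(text: str) -> str:
        # Ignore case, whitespace differences, and a trailing period.
        return " ".join(text.split()).rstrip(".").lower()

    # Assumption: naive split at a period followed by whitespace.
    sentences = re.split(r"(?<=\.)\s+", clause_text.strip())
    return normalize(quote) in {normalize(s) for s in sentences}


clause = (
    "Except as expressly provided in the Order Form, renewal of promotional "
    "or one-time priced subscriptions resets to list price."
)
print(is_full_sentence_quote(clause, clause))                          # True
print(is_full_sentence_quote("renewal resets to list price", clause))  # False
```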

### Format

Prepend the work-product header from `~/.claude/plugins/config/claude-for-legal/commercial-legal/CLAUDE.md` `## Outputs` (it differs by user role — see `## Who's using this`).

```markdown
[WORK-PRODUCT HEADER — per plugin config ## Outputs]
<!-- Remove the header above if forwarding outside the legal-privileged circle (e.g., to a business stakeholder, counterparty, or vendor). Confirm the correct marking for your jurisdiction and matter before forwarding. -->

**[Counterparty] [Agreement type]** — [READY TO SIGN | NEEDS CHANGES | BLOCKED]

[One paragraph: what this agreement does, in business terms. Not "Master Services
Agreement for the provision of cloud-based analytics" — "this is the contract
for the dashboard tool the marketing team wants."]

[One paragraph: what the stakeholder needs to know. The catch, if there is one.
The thing that will surprise them later if nobody tells them now. E.g., "Heads
up: this auto-renews every year and we have to cancel 60 days out. I've added
it to the tracker but you should know." Or: "Clean agreement, no surprises,
cleared to sign."]

<!-- Do not claim "I've added it to the tracker" unless `renewal-tracker` has
actually been run for this contract — see Verify tracker entries before
asserting them below. -->

**What you need to do:**
- [ ] [Action item, if any: "confirm the team is okay with data living in the EU"
  or "nothing, I'll route for signature"]

**Approval:** [who's approving and expected timing]
```

**Verify tracker entries before asserting them.** Before the summary says "I've added it to the tracker" (or any equivalent: "it's in the tracker," "tracked," "set a reminder"), verify that `renewal-tracker` has been run for this contract. Check the outputs folder or the matter folder for a `renewal-tracker` output that names this counterparty / agreement. If there isn't one, do one of the following:

- Run `renewal-tracker` for this contract first, then write the summary.
- Write the summary without asserting the tracker entry, and include an action item: "Add to renewal tracker (not yet done)."

Claiming a tracker entry exists when it does not is worse than omitting the reassurance, because the stakeholder then trusts a reminder that will never fire. To say "tracked" truthfully, run the tracker. If the truth is "you should add this to your calendar, I haven't logged it," say that.
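
The tracker check can be sketched as a lookup in the register that `renewal-tracker` maintains, `~/.claude/plugins/config/claude-for-legal/commercial-legal/renewal-register.yaml`. The function names are this example's own.

```python
from pathlib import Path

REGISTER = Path(
    "~/.claude/plugins/config/claude-for-legal/commercial-legal/renewal-register.yaml"
).expanduser()


def has_tracker_entry(register: Path, counterparty: str) -> bool:
    """Hypothetical helper: True if the renewal register mentions the counterparty."""
    needle = counterparty.lower()
    return register.exists() and needle in register.read_text(encoding="utf-8").lower()


def tracker_line(counterparty: str, register: Path = REGISTER) -> str:
    """Hypothetical helper: assert the entry only when the register backs it up."""
    if has_tracker_entry(register, counterparty):
        return "I've added it to the tracker."
    return "- [ ] Add to renewal tracker — not yet done."
```

Matching on the counterparty alone can be fooled by an older agreement with the same vendor, so confirm the register entry names this agreement too.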

### What to translate

| Legal finding | Business translation |
|---|---|
| "Liability capped at 12 months fees" | "If they break something, the most we can recover is a year's worth of what we paid them." |
| "No termination for convenience" | "Once we sign, we're locked in for the full term — we can't just cancel if we stop using it." |
| "Auto-renewal with 60-day notice" | "This renews automatically every year. To cancel, we have to tell them two months before the renewal date." |
| "No IP indemnity" | "If someone sues us claiming this tool infringes their patent, the vendor isn't on the hook to defend us." |
| "Subprocessor list not disclosed" | "We don't know what other companies will have access to our data through them." |
| "Data deletion within 30 days of termination" | "When we cancel, they delete our data within a month. Export anything you need before then." |
| "SLA credits capped at 10% of monthly fee" | "If the service goes down, we get a small credit back. It won't cover the cost of the downtime to the business." |

### What NOT to include

- Section numbers
- Defined terms in quotes
- The word "indemnification" (say "they cover us if" / "we cover them if")
- The word "notwithstanding"
- Risk matrices with colored dots (unless this stakeholder has specifically asked for them before)
- Caveats about how this isn't legal advice — the stakeholder knows who sent it
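
Most of this list can be screened with a quick pattern pass over the draft. A minimal sketch; the patterns are heuristics and the names are hypothetical, so treat a hit as a prompt to reread rather than a verdict.

```python
import re
from typing import List

# Hypothetical heuristics, one per item on the "do not include" list.
LEGALESE = {
    "section number": re.compile(r"(?:§|\bsection)\s*\d", re.IGNORECASE),
    # Capitalized words in straight quotes, e.g. "Customer Data".
    "defined term": re.compile(r'"[A-Z][a-z]+(?: [A-Z][a-z]+)*"'),
    "indemnification": re.compile(r"\bindemnif", re.IGNORECASE),
    "notwithstanding": re.compile(r"\bnotwithstanding\b", re.IGNORECASE),
    "risk dots": re.compile("[🔴🟠]"),
    "advice caveat": re.compile(r"\blegal advice\b", re.IGNORECASE),
}


def legalese_hits(summary: str) -> List[str]:
    """Hypothetical helper: return the label of every pattern found in the draft."""
    return [label for label, pattern in LEGALESE.items() if pattern.search(summary)]
```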

## When the review found problems

If the review has 🔴 or 🟠 issues, the summary still needs to be two paragraphs — but the second paragraph is "here's what we're pushing back on and why."

```markdown
[WORK-PRODUCT HEADER — per plugin config ## Outputs]
<!-- Remove the header above if forwarding outside the legal-privileged circle. -->

**[Counterparty] [Agreement type]** — NEEDS CHANGES

[What it is, one paragraph.]

We're going back to them on [N] things before this is ready. The main one:
[the critical issue in plain English — "they want the right to use our data
to improve their product, which means our competitors' instance gets smarter
from our data"]. We've asked them to strike it. [Realistic assessment: "They'll
probably agree" / "This might be a sticking point — will keep you posted."]

**What you need to do:**
- [ ] Nothing yet — I'll let you know when it's back from them.
  OR
- [ ] [Business decision they need to make: "If they won't budge on X, are you
  okay with Y, or do we walk?"]
```

## Handoffs

**From vendor-agreement-review / saas-msa-review:** Those skills produce the full memo. This skill reads the memo and compresses it. Don't re-review the contract — read the review.

**To the stakeholder:** Via whatever channel `~/.claude/plugins/config/claude-for-legal/commercial-legal/CLAUDE.md` says. If Slack, keep it under 150 words. If email, the format above is fine as-is.

## Escalation fan-out reconciliation

The upstream review is a one-to-many producer: it can name five escalation targets (Deputy GC, CISO, Privacy Officer, CFO, business owner) across different findings. `escalation-flagger` routes one finding at a time. Without a reconciliation step, the Deputy GC sees the memo and the other four approvers never do.

Before producing the summary, read the upstream review memo and tally escalations:

1. **Count the escalation targets the review named.** Look for the routing / escalation block at the end of the review, or for per-finding "escalate to [X]" tags. De-dupe by approver name — a reviewer named for two findings counts once.
2. **Count the escalations actually routed.** Read the review folder (or matter folder) for `escalation-*.md` drafts produced by `escalation-flagger` since the review was written. Each draft names one approver.
3. **Reconcile.** If N approvers were named and M drafts exist, (N − M) escalations have not been routed.
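
The three steps amount to a set difference over approver names. A minimal sketch, assuming the names have already been extracted from the memo and the drafts and are spelled consistently apart from case; the function name is hypothetical.

```python
from typing import Dict, Iterable, List, Tuple


def reconcile(named: Iterable[str], drafted: Iterable[str]) -> Tuple[int, int, List[str]]:
    """Hypothetical helper: return (M routed, N named, unrouted approvers)."""
    def key(name: str) -> str:
        return name.strip().lower()  # assumption: names differ only by case/spacing

    targets: Dict[str, str] = {}
    for name in named:
        targets.setdefault(key(name), name.strip())  # first spelling wins
    routed = {key(name) for name in drafted}
    unrouted = [name for k, name in targets.items() if k not in routed]
    return len(targets) - len(unrouted), len(targets), unrouted


print(reconcile(["Deputy GC", "CISO", "CISO", "CFO"], ["deputy gc"]))
# (1, 3, ['CISO', 'CFO'])
```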

Include a short reconciliation block in the summary — above the checklist, below the catch paragraph:

```markdown
**Escalation status:** [M] of [N] escalation targets routed. The following have not been routed and require action:
- [Approver name] — [one line on the finding that named them]
- [Approver name] — [one line]
```

If all N have been routed:

```markdown
**Escalation status:** [N] of [N] escalation targets routed.
```

If the upstream review surfaced no escalations, omit the block.
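
The three cases (some unrouted, all routed, none named) can be sketched as one renderer. The function name and the shape of its arguments are assumptions; the wording follows the templates in this section.

```python
from typing import Dict


def escalation_block(total: int, unrouted: Dict[str, str]) -> str:
    """Hypothetical helper: `unrouted` maps approver name to a one-line finding."""
    if total == 0:
        return ""  # no escalations surfaced: omit the block
    routed = total - len(unrouted)
    status = f"**Escalation status:** {routed} of {total} escalation targets routed."
    if not unrouted:
        return status
    lines = [status + " The following have not been routed and require action:"]
    # \u2014 is the dash separator used in the template.
    lines += [f"- {name} \u2014 {finding}" for name, finding in unrouted.items()]
    return "\n".join(lines)
```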

**Do not omit a named approver from the reconciliation because the stakeholder wouldn't recognize the name.** Business stakeholders often do not know who the Privacy Officer or CISO is. The reconciliation is internal-facing: it tells the lawyer sending the summary, not the stakeholder, whether all the routing is done. If the stakeholder-facing summary needs to stay narrow, the reconciliation can live in a "routing status" footer or attached note, but it has to exist. A summary that implies routing is complete when it is not is worse than no summary.

**Word-count carve-out.** The escalation reconciliation block is exempt from the 200-word cap. Length-cap discipline on the summary body stays; the reconciliation is housekeeping, not narrative.
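
In practice the carve-out means removing the block before counting. A minimal sketch, assuming the block is the `**Escalation status:**` line plus the bullet lines directly under it; the names are hypothetical.

```python
import re

# Assumption: status line followed immediately by zero or more "- " bullets.
ESCALATION_BLOCK = re.compile(
    r"^\*\*Escalation status:\*\*.*(?:\n- .*)*", re.MULTILINE
)


def body_word_count(summary: str) -> int:
    """Hypothetical helper: count words with the reconciliation block removed."""
    body = ESCALATION_BLOCK.sub("", summary)
    # Count only tokens that contain a letter or digit.
    return sum(1 for tok in body.split() if any(c.isalnum() for c in tok))
```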

**When no escalation-flagger drafts exist.** If the upstream review named approvers and no drafts are in the folder, treat the count as M = 0. The reconciliation block lists all N as unrouted. That is the finding.

## A note on tone

Stakeholders remember two things about legal: did it block me, and did it make sense. This skill is how legal makes sense. Write like you're explaining it to a smart colleague over coffee, not like you're writing a memo to file.

If the honest summary is "this is fine, sign it," say that. Don't pad a clean review into three paragraphs to look thorough.
