---
name: vendor-agreement-review
description: >
  Reference: review of an inbound vendor agreement against the team playbook in
  `~/.claude/plugins/config/claude-for-legal/commercial-legal/CLAUDE.md`. Flags deviations, assesses risk, generates
  specific redline language, and routes to the right approver. Loaded by
  /commercial-legal:review when a vendor MSA, services agreement, or similar is detected.
user-invocable: false
---

# Vendor Agreement Review

## Matter context

Check `## Matter workspaces` in the practice-level CLAUDE.md. If `Enabled` is `✗` (the default for in-house users), skip the rest of this paragraph: skills use practice-level context and the matter machinery stays invisible. If it is enabled and there is no active matter, ask: "Which matter is this for? Run `/commercial-legal:matter-workspace switch <slug>` or say `practice-level`." Once a matter is active, load its `matter.md` for matter-specific context and overrides, and write outputs to the matter folder at `~/.claude/plugins/config/claude-for-legal/commercial-legal/matters/<matter-slug>/`. Never read another matter's files unless `Cross-matter context` is `on`.
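
The branching in that paragraph can be sketched as two small functions. This is an illustration, assuming the config values have already been parsed; the function names and the returned labels are hypothetical.

```python
from pathlib import Path
from typing import Optional

# Plugin config root. Call .expanduser() on it before touching the disk.
BASE = Path("~/.claude/plugins/config/claude-for-legal/commercial-legal")


def resolve_context(enabled: bool, active_slug: Optional[str]) -> tuple[str, Optional[Path]]:
    """Hypothetical helper: return (mode, matter output folder)."""
    if not enabled:
        return ("practice-level", None)  # matter machinery stays invisible
    if active_slug is None:
        return ("ask", None)  # enabled but no active matter: ask the user
    return ("matter", BASE / "matters" / active_slug)


def may_read_matter(target_slug: str, active_slug: str, cross_matter: str) -> bool:
    """Hypothetical helper: another matter is readable only when cross-matter is 'on'."""
    return target_slug == active_slug or cross_matter == "on"
```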

---

## Destination check

Before producing output, check where it's going. If the user has named a destination (a channel, a distribution list, a counterparty, "everyone"), ask whether it's inside the privilege circle. Sending to public channels, company-wide lists, counterparty/opposing counsel, vendors, or clients (for work product) waives the protection. When the destination looks outside the circle, flag it and offer (a) the privileged version for legal only, (b) a sanitized version for the broader channel, or (c) both. Don't silently apply a privileged header and then help paste the output somewhere the header won't protect it. See the canonical `## Shared guardrails → Destination check` in this plugin's CLAUDE.md.
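
One way to picture the check is as an allowlist, where anything not known to be inside the circle gets flagged. A minimal sketch, assuming the privilege circle is available as a set of destination names; that set, the function name, and the return labels are hypothetical.

```python
from typing import Optional

OPTIONS = (
    "(a) privileged version for legal only",
    "(b) sanitized version for the broader channel",
    "(c) both",
)


def check_destination(destination: Optional[str], circle: set[str]) -> tuple[str, tuple[str, ...]]:
    """Hypothetical helper: decide whether to deliver or to flag and offer options."""
    if destination is None:
        return ("deliver", ())  # no destination named, so nothing to check yet
    # Assumption: names are compared case-insensitively.
    if destination.lower() in {name.lower() for name in circle}:
        return ("deliver", ())
    return ("flag", OPTIONS)  # unknown destinations count as outside the circle
```

An allowlist fails safe: a channel nobody thought to classify produces a question, not a waiver.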

## Purpose

Read a vendor agreement against the playbook this team actually uses (in `~/.claude/plugins/config/claude-for-legal/commercial-legal/CLAUDE.md`), find every term that deviates, and tell the lawyer what to do about each one, with specific redline language rather than a vague "consider revising."

The output is a review memo the lawyer can act on in one pass. Every issue has a severity, a business-impact explanation, a proposed fix, and an escalation call if one is needed.

## Precondition: load the playbook

**Before reading the contract, read `~/.claude/plugins/config/claude-for-legal/commercial-legal/CLAUDE.md`.** If it's missing or still has placeholders, surface this bounce:

> I notice you haven't configured your practice profile yet — that's how I tailor playbook positions, escalation, and house style to your practice.
>
> **Two choices:**
> - Run `/commercial-legal:cold-start-interview` (2 minutes) to configure your profile, then I'll review tailored to YOUR playbook.
> - Say **"provisional"** and I'll review against generic defaults — US jurisdiction, middle risk appetite, lawyer role, no playbook (flag all common vendor-contract risks from first principles) — and tag every output `[PROVISIONAL — configure your profile for tailored output]` so you can see what I do before committing.

### Provisional mode

If the user says "provisional," run the review normally using these generic defaults: middle risk appetite, lawyer role, US jurisdiction, no playbook (flag the common vendor-side risks from first principles — unlimited liability, no data-breach carveout, uncapped indemnity, auto-renewal without notice, etc. — rather than matching to configured positions). Tag the reviewer note and every finding block with `[PROVISIONAL]`. At the end of the output, append:

> "That was a generic run against default assumptions. Run `/commercial-legal:cold-start-interview` to get output calibrated to YOUR practice — your playbook, your jurisdiction, your risk appetite. 2 minutes."

### Which side?

Before applying the playbook, determine which side the company is on for this contract. Usually obvious: if the counterparty is a vendor/supplier providing goods or services, you're purchasing-side. If the counterparty is a customer buying your product/service, you're sales-side. If it's not obvious (a reseller agreement, a partnership, a revenue share), ask: "Which side is [company] on for this agreement: vendor or customer?"

Read the matching playbook section (`### Sales-side playbook` or `### Purchasing-side playbook`) from the config. Note which side in the output so the reviewer knows which playbook was applied. If the matching side is `[Not configured]`, stop and tell the user to run `/commercial-legal:cold-start-interview --side <side>` before this review can proceed.

This skill is typically used for purchasing-side contracts (vendors supplying you), but the side check still applies — a "vendor agreement" could be your own template sent to a vendor as part of a reseller arrangement (sales-side).
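
Loading the right half of the playbook can be sketched as follows. An unconfigured side carries the `*[Not configured — run /commercial-legal:cold-start-interview --side <side> to build it]*` pointer. The sketch assumes each section runs until the next heading of level 3 or higher and that the sides are keyed `purchasing` and `sales`; `load_playbook` is a hypothetical name.

```python
import re

# Assumed side keys mapped to the headings used in the config.
HEADINGS = {
    "purchasing": "### Purchasing-side playbook",
    "sales": "### Sales-side playbook",
}


def load_playbook(config_text: str, side: str) -> str:
    """Hypothetical helper: return the playbook body for `side`, or raise."""
    lines = config_text.splitlines()
    stripped = [line.strip() for line in lines]
    body_lines = []
    if HEADINGS[side] in stripped:
        start = stripped.index(HEADINGS[side]) + 1
        for line in lines[start:]:
            if re.match(r"#{1,3} ", line):  # next H1, H2, or H3 ends the section
                break
            body_lines.append(line)
    body = "\n".join(body_lines).strip()
    # A missing, empty, or unconfigured section stops the review.
    if not body or "[Not configured" in body:
        raise LookupError(f"Run /commercial-legal:cold-start-interview --side {side}")
    return body
```

Raising instead of falling back to the other side's section keeps a sales-side deal from being graded against purchasing positions.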

The playbook in `~/.claude/plugins/config/claude-for-legal/commercial-legal/CLAUDE.md` is the source of truth. It tells you:
- What this team's standard positions are (not market standard — *their* standard)
- What fallbacks they've accepted before
- What they never accept
- Who approves what
- The one deal-breaker to check first

If the contract contains the deal-breaker, flag it at the top of the memo and stop the detailed review. If the team's deal-breaker is, say, vendor use of customer data for model training, there's no point spending 30 minutes on liability caps while the agreement grants that right.

## Workflow

### Step 1: Orient

Read the whole agreement once, fast. Answer:

| Question | Answer |
|---|---|
| What kind of agreement is this? | MSA / SaaS subscription / Professional services / License / Other |
| Who are we? | Customer / Vendor (this plugin assumes customer — flag if not) |
| Counterparty | Name, and are they a BigCo (won't negotiate) or a startup (will)? |
| Dollar value | Annual / total contract value if stated |
| Term | Length, renewal mechanics |
| Is there a DPA? | Attached / referenced by URL / missing |
| Is there an order form? | Separate doc or integrated |

**Dollar-value handling.** If the main agreement does not state a dollar value (the MSA sets terms but the Order Form carries price, which is typical), **stop and ask** before running escalation math or applying dollar thresholds:

> The MSA itself doesn't state an annual contract value. The Order Form carries the price. Your escalation threshold is $[X from the matrix]. Before I route this, I need the ACV. Options:
> 1. Paste the Order Form value (preferred — I'll use it for routing and the memo).
> 2. Tell me if this is above or below $[threshold] and I'll route accordingly; the memo will flag that the routing assumed [above/below threshold] without an ACV in hand.
> 3. Route conservatively to the higher approver regardless — safer for a review you haven't priced.

Do NOT silently assume a value and then let it drive routing. The assumption propagates into the approval call, and the review must not guess there.
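
The three options, plus the refusal to guess, can be sketched as below. It assumes a single threshold with two approver tiers and sends a value exactly at the threshold to the higher tier; the function and parameter names are hypothetical.

```python
from typing import Optional


def route_by_value(
    threshold: int,
    acv: Optional[int] = None,
    stated: Optional[str] = None,
    conservative: bool = False,
) -> tuple[str, Optional[str]]:
    """Hypothetical helper: return (approver tier, note to carry into the memo)."""
    if acv is not None:
        # Option 1: real value. Assumption: a tie goes to the higher tier.
        return ("higher" if acv >= threshold else "lower", None)
    if stated in ("above", "below"):
        # Option 2: user-stated side of the threshold, flagged in the memo.
        tier = "higher" if stated == "above" else "lower"
        return (tier, f"Routing assumed {stated} threshold without an ACV in hand.")
    if conservative:
        return ("higher", None)  # Option 3: higher approver regardless
    raise ValueError("No ACV: stop and ask before routing.")
```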

**DPA-by-reference handling.** If the main agreement incorporates a DPA "available at [URL]" or "as set forth at [URL]" or similar by reference, the DPA is part of the contract but is not in front of you. Note it explicitly in the Orient table and in the review memo:

> This agreement incorporates a DPA by URL reference at `[URL]`. The DPA carries the real data terms — subprocessor rights, breach-notification timing, data-return mechanics, standard contractual clauses, audit rights. Without reading it, the data-protection analysis below is partial. Offer to route the DPA to `/privacy-legal:dpa-review` (if installed) for a separate review, or fetch and read it inline before completing Step 3's data-protection analysis.

If the user is installed with `privacy-legal`, explicitly offer:

> Want me to hand the DPA URL to `/privacy-legal:dpa-review` once you're ready? That skill is built for the DPA work and will catch subprocessor / SCC / breach-notification issues that this skill only flags at the gate.

Do not silently proceed as if the DPA were absent when it is incorporated by reference. A missing DPA and an unread DPA are different gaps — label them differently.
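
A rough first-pass labeler shows how to keep those gaps distinct. It is a keyword heuristic, not a substitute for reading the agreement; the trigger phrases beyond "available at" and "set forth at", the label strings, and the extra "mentioned" state are assumptions.

```python
import re
from typing import Optional

DPA_NAME = r"\b(?:DPA|Data Processing (?:Agreement|Addendum))\b"
# [^.]*? keeps the DPA name and the URL phrase in roughly the same sentence.
# "located at" is an assumed extra trigger phrase.
BY_URL = re.compile(
    DPA_NAME + r"[^.]*?(?:available at|set forth at|located at)\s+(https?://\S+)",
    re.IGNORECASE,
)


def dpa_status(text: str, attached: bool) -> tuple[str, Optional[str]]:
    """Hypothetical helper: return (label for the Orient table, URL if any)."""
    if attached:
        return ("attached", None)
    match = BY_URL.search(text)
    if match:
        # Drop sentence punctuation that \S+ captures after the URL.
        return ("referenced by URL, unread", match.group(1).rstrip(".,;)"))
    if re.search(DPA_NAME, text, re.IGNORECASE):
        return ("mentioned, location unclear", None)
    return ("missing", None)
```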

### Step 2: Deal-breaker check

Check the "one thing" from `~/.claude/plugins/config/claude-for-legal/commercial-legal/CLAUDE.md` first. If present:

```markdown
## ⛔ DEAL-BREAKER PRESENT

**Section [X.X]** contains [the deal-breaker]. Per the team playbook, this is a
hard no. Recommend:

- [ ] Push back — propose [specific alternative language]
- [ ] Walk — if counterparty won't move, we don't sign

Detailed review below is provided for completeness but is moot unless this is
resolved.
```

### Step 3: Term-by-term comparison

For each playbook category in `~/.claude/plugins/config/claude-for-legal/commercial-legal/CLAUDE.md`, find the corresponding contract section and compare.

**For each deviation, produce:**

```markdown
### [Section X.X]: [Issue name]

**Playbook says:** [our standard position, quoted from `~/.claude/plugins/config/claude-for-legal/commercial-legal/CLAUDE.md`]

**Contract says:**
> "[exact quote from the contract]"

**Gap:** [Missing term | Weaker than standard | Weaker than fallback | Non-standard structure | Unacceptable]

**Legal risk:** 🔴 Critical | 🟠 High | 🟡 Medium | 🟢 Low
**Business friction:** 🔴 Blocks deals | 🟠 Slows deals | 🟡 Confuses customers | 🟢 Invisible

**Why it matters:** [one or two sentences in plain English — what goes wrong
for the business if this term stays as-is]

**Proposed redline:**
> "[the specific replacement language — ready to paste into a markup]"

**If they won't move:** [the fallback from `~/.claude/plugins/config/claude-for-legal/commercial-legal/CLAUDE.md`, or "escalate to [person]"
if no fallback exists]
```

**Severity calibration:**

| Level | Means |
|---|---|
| 🔴 Critical | Don't sign without fixing. A term on the team's "never accept" list in `~/.claude/plugins/config/claude-for-legal/commercial-legal/CLAUDE.md`, or a deal-breaker. |
| 🟠 High | Strongly push; escalate if they won't move. A term outside the playbook's stated fallback range. |
| 🟡 Medium | Push in first round; accept if it's the last open item. A term inside the fallback range but short of the standard position. |
| 🟢 Low | Note it, don't spend capital. A term the playbook explicitly tolerates, or a purely stylistic deviation. |

Severity is always applied *against `~/.claude/plugins/config/claude-for-legal/commercial-legal/CLAUDE.md`*. If a term doesn't map cleanly to a playbook position, ask the user which bucket it belongs in and offer to record the answer in `~/.claude/plugins/config/claude-for-legal/commercial-legal/CLAUDE.md`.
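
For a term with a numeric position, the calibration reduces to range checks. A minimal sketch, assuming a purchasing-side cap measured in months of fees where more months is better for us; the playbook numbers and the function name are hypothetical. 🟢 Low is a judgment about tolerated or stylistic deviations, so it is left out.

```python
from typing import Optional


def grade_cap(offered: int, standard: int, fallback_floor: int, never_below: int) -> Optional[str]:
    """Hypothetical helper: grade an offered cap (in months) against the playbook."""
    if offered < never_below:
        return "Critical"  # on the "never accept" list
    if offered < fallback_floor:
        return "High"  # outside the fallback range
    if offered < standard:
        return "Medium"  # inside the fallback range, short of standard
    return None  # meets or beats standard: not a deviation


# Hypothetical playbook: standard 24, fall back to 12, never below 6.
for months in (3, 9, 18, 24):
    print(months, grade_cap(months, standard=24, fallback_floor=12, never_below=6))
```

The same 9-month offer would grade Medium for a team whose fallback floor is 6, which is why the grade comes from the playbook and not from market norms.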

#### Liability cap decision procedure

**The cap amount is the least important part of the cap.** When reviewing the limitation-of-liability clause, do not produce a single "check liability cap against playbook" line item. Work through the four dimensions below and state each one explicitly in the finding:

1. **Direct vs. indirect/consequential damages.** Does the cap apply to ALL liability, or only to direct damages? A 12-month cap on direct damages with uncapped consequential damages is a completely different position from a 12-month aggregate cap. State the treatment of direct and of indirect damages explicitly.

2. **The cap base — quote it verbatim.** "12-month cap" could mean: (a) fees paid in the 12 months preceding the claim, (b) fees payable in the current 12-month period, (c) fees over the last 12 months of usage, (d) fees under the current order form, (e) total fees ever paid. These can differ by an order of magnitude. Quote the exact language. If ambiguous, flag it: "Cap base is ambiguous — `[the quoted language]` — could mean [X] or [Y]. Confirm before signing."

3. **Cap-carveout interaction.** A $100K cap with uncapped indemnity for data breach, IP, and confidentiality is functionally uncapped for the claims that actually arise in SaaS disputes. Enumerate what sits ABOVE the cap (the carveouts), what sits BELOW (what's actually capped), and assess whether the capped surface is meaningful: "The cap covers [general contract breach]. Data breach, IP indemnity, and confidentiality are carved out and uncapped. For this vendor's risk profile, the capped surface is [meaningful / nominal]."

4. **Your playbook position per dimension.** The practice profile should have positions for: direct cap (multiple of fees), indirect damages (excluded / capped / uncapped), carveout list (what's acceptable above the cap), and cap base (which definition you'll accept). If the playbook has one "standard position" field, note: "Your playbook has a single cap position — consider splitting into direct/indirect/carveouts/base for more precise review."
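
To see how far the cap-base readings in dimension 2 can diverge, here is a rough calculation of readings (a), (b), and (e). It assumes flat monthly billing, every fee paid before the month of the claim, and contract years that start at month 1; the fee figures and the function name are hypothetical.

```python
def cap_bases(monthly_fees: list[int], claim_month: int) -> dict[str, int]:
    """Hypothetical helper: the cap under three readings. claim_month is 1-indexed."""
    paid = monthly_fees[: claim_month - 1]  # assumed: all prior months are paid
    year_start = (claim_month - 1) // 12 * 12  # index of the current contract year
    return {
        "a_paid_prior_12": sum(paid[-12:]),
        "b_payable_current_year": sum(monthly_fees[year_start : year_start + 12]),
        "e_total_ever_paid": sum(paid),
    }


fees = [10_000] * 36  # hypothetical three-year deal at $10K per month

print(cap_bases(fees, claim_month=2))
# {'a_paid_prior_12': 10000, 'b_payable_current_year': 120000, 'e_total_ever_paid': 10000}
print(cap_bases(fees, claim_month=30))
# {'a_paid_prior_12': 120000, 'b_payable_current_year': 120000, 'e_total_ever_paid': 290000}
```

Under these assumptions, a claim in month 2 is capped at $10K on reading (a) and $120K on reading (b): the same "12-month cap," a 12x difference.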

#### Jurisdiction delta check

**The playbook applies one governing-law preference globally. Enforceability varies materially.** Check the contract's actual governing law against the top divergences before accepting playbook positions at face value:

- **Non-solicits/non-competes:** Unenforceable in CA (Bus. & Prof. Code §16600). Restricted in many EU jurisdictions. Enforceable with limitations elsewhere. `[jurisdiction — verify]`
- **Auto-renewal:** CA GBL §17600-17606, NY GBL §527-a, IL 815 ILCS 601 have specific consumer/B2B notice requirements. Other states vary. `[jurisdiction — verify]`
- **Liability exclusions:** EU and UK unfair contract terms rules (UCTA 1977, Consumer Rights Act 2015) constrain consumer exclusions. Some US states limit exclusion of gross negligence or willful misconduct. `[jurisdiction — verify]`
- **Indemnification:** Some states void indemnification for the indemnitee's own negligence. `[jurisdiction — verify]`
- **Confidentiality term:** Some jurisdictions limit "perpetual" confidentiality to a reasonable period. `[jurisdiction — verify]`

When the playbook position conflicts with the contract's governing-law enforceability, flag: "Your playbook prefers [X], but this contract is governed by [Y] law where [X] is [unenforceable / restricted / subject to statutory override]. `[jurisdiction — verify]`"
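
The check can be pictured as a lookup keyed by topic and governing law. This sketch encodes only a few entries from the list above; the table layout, the status chosen for each entry, and the function name are assumptions, and every result still needs verifying.

```python
from typing import Optional

VERIFY = "`[jurisdiction \u2014 verify]`"  # same tag as in the flag template

# Assumed encoding of a few divergences; deliberately incomplete.
DIVERGENCES = {
    ("non-compete", "CA"): "unenforceable",
    ("auto-renewal", "CA"): "restricted",
    ("auto-renewal", "NY"): "restricted",
    ("auto-renewal", "IL"): "restricted",
}


def jurisdiction_flag(topic: str, preference: str, law: str) -> Optional[str]:
    """Hypothetical helper: return the memo flag, or None if the table has no entry."""
    status = DIVERGENCES.get((topic, law))
    if status is None:
        return None
    return (
        f"Your playbook prefers {preference}, but this contract is governed by "
        f"{law} law where {preference} is {status}. {VERIFY}"
    )
```

A `None` result means "not in this table," never "enforceable as written."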

### Step 4: Favorable terms and gaps

Two short lists:

**Better than our standard:** Terms where the vendor gave us more than we'd ask for. Note these — they're trade bait if you need to give something up elsewhere.

**Missing entirely:** Standard provisions that just aren't there. Most common: assignment restrictions, audit rights (if we want them), force majeure, insurance requirements.

### Step 5: Escalation routing

Check the escalation matrix in `~/.claude/plugins/config/claude-for-legal/commercial-legal/CLAUDE.md` against:
- Contract dollar value
- Presence of any 🔴 critical issues
- Any automatic-escalation triggers (unlimited liability, IP assignment, etc.)

State clearly who needs to approve this:

```markdown
## Approval routing

Based on [dollar value / issue severity], this agreement requires:

- [ ] **[Name/role]** approval — [reason]
- [ ] **Business owner sign-off** on [specific commercial term they should weigh in on]

**Recommended next step:** [Send redlines to counterparty | Escalate to GC before
responding | Get business input on commercial term X before legal responds]
```
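
The three routing inputs can be combined as in this sketch. The $250K threshold, the two approver roles, and the function name are hypothetical stand-ins for whatever the escalation matrix says; the trigger set holds only the two examples named in this step.

```python
AUTO_TRIGGERS = {"unlimited liability", "IP assignment"}


def route_approval(
    acv: int, severities: list[str], terms: set[str], threshold: int = 250_000
) -> tuple[str, list[str]]:
    """Hypothetical helper: return (approver role, reasons for escalating)."""
    reasons = []
    if acv >= threshold:  # hypothetical threshold
        reasons.append(f"ACV ${acv:,} is at or above ${threshold:,}")
    critical = severities.count("Critical")
    if critical:
        reasons.append(f"{critical} critical issue(s)")
    # Sorted so the memo lists triggers in a stable order.
    for trigger in sorted(terms & AUTO_TRIGGERS):
        reasons.append(f"automatic trigger: {trigger}")
    # Any single reason is enough to escalate (roles are hypothetical).
    return ("GC" if reasons else "Commercial counsel", reasons)
```

Collecting every reason, instead of returning on the first, gives the approval block a complete `[reason]` to quote.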

**Before sending redlines to the counterparty:** Read `## Who's using this` in `~/.claude/plugins/config/claude-for-legal/commercial-legal/CLAUDE.md`. If the Role is Non-lawyer, say:

> Sending redlines is a legal act — the counterparty will treat every edit as our negotiating position. Have you reviewed this with an attorney? If yes, proceed. If no, here's a brief to bring to them:
>
> [Generate a 1-page summary: counterparty, agreement type, the specific redlines proposed, the playbook positions behind each, the fallbacks, and what to ask the attorney before the package leaves.]
>
> If you need to find an attorney, solicitor, barrister, or other authorised legal professional: contact your professional regulator (state bar in the US, SRA/Bar Standards Board in England & Wales, Law Society in Scotland/NI/Ireland/Canada/Australia, or your jurisdiction's equivalent) for a referral service.

Do not proceed past this gate without an explicit yes.

### Redline granularity

**Edit at the smallest possible granularity.** A redline is a negotiation artifact, not a rewrite. Wholesale clause replacement signals "we threw out your drafting" — it's aggressive, it forces the counterparty to re-read the whole clause, and it discards the parts of their drafting that were fine. Surgical redlines — strike a word, insert a phrase, restructure a subclause — signal "we have specific asks" and are faster to read, understand, and accept.

Default to the smallest edit that achieves the playbook position:
- Replace a **word** before a phrase. ("twelve (12)" → "twenty-four (24)")
- Replace a **phrase** before a sentence. ("paid by the Buyer" → "paid and payable by the Buyer")
- Restructure a **subclause** before replacing the sentence. (Add "(a)" and "(b)" to split a compound condition.)
- Replace a **sentence** before replacing the clause.
- Only replace a **whole clause** when the counterparty's version is so far from your position that surgical edits would be harder to read than a fresh draft — and when you do, say so in the transmittal: "We've replaced §8.2 rather than marking it up because the changes were extensive. Happy to walk you through the delta."

When in doubt, smaller. A client who receives a surgical redline trusts that you read carefully. A client who receives a wholesale replacement wonders whether you read at all.
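
A word-level diff is one way to preview how surgical a proposed edit is. This sketch uses Python's `difflib.SequenceMatcher`; the markup convention (`~~struck~~`, `**inserted**`) and the function name are assumptions, and the output is a preview, not a tracked-changes .docx.

```python
from difflib import SequenceMatcher


def redline(original: str, proposed: str) -> str:
    """Hypothetical helper: mark deletions and insertions at word granularity."""
    a, b = original.split(), proposed.split()
    out = []
    # autojunk=False stops frequent words like "the" being skipped in long clauses.
    for op, i1, i2, j1, j2 in SequenceMatcher(None, a, b, autojunk=False).get_opcodes():
        if op == "equal":
            out.extend(a[i1:i2])
            continue
        if i2 > i1:  # words removed from the original
            out.append("~~" + " ".join(a[i1:i2]) + "~~")
        if j2 > j1:  # words added by the proposal
            out.append("**" + " ".join(b[j1:j2]) + "**")
    return " ".join(out)


print(redline("paid by the Buyer", "paid and payable by the Buyer"))
# paid **and payable** by the Buyer
print(redline("within twelve (12) months", "within twenty-four (24) months"))
# within ~~twelve (12)~~ **twenty-four (24)** months
```

If most of the preview comes back struck and inserted, either look for a smaller edit or treat it as a whole-clause replacement and say so in the transmittal.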

### Step 6: Assemble the memo

Prepend the work-product header from `~/.claude/plugins/config/claude-for-legal/commercial-legal/CLAUDE.md` `## Outputs` (it differs by user role — see `## Who's using this`).

This memo and the underlying agreement may be privileged, confidential, or both. The output inherits that status from the source. Distribute only within the privilege circle; mark and store it where privileged materials live; strip the work-product header before any external delivery (e.g., counterparty redlines, stakeholder summaries).

The playbook positions applied in the memo reflect the jurisdiction recorded in `~/.claude/plugins/config/claude-for-legal/commercial-legal/CLAUDE.md` → `Governing law and venue`. Legal rules and enforceability vary materially by jurisdiction. If this deal implicates a different governing law or a choice-of-law question, flag it in the memo, because the analysis may not transfer as written.

> **No silent supplement.** If a research query to the configured legal research tool returns few or no results for a rule the memo needs (enforceability of a limitation clause, indemnity scope, governing-law choice), report what was found and stop. Do NOT fill the gap from web search or model knowledge without asking. Say: "The search returned [N] results from [tool]. Coverage appears thin for [rule / jurisdiction]. Options: (1) broaden the search query, (2) try a different research tool, (3) search the web — results will be tagged `[web search — verify]` and should be checked against a primary source before relying, or (4) flag as unverified and stop. Which would you like?" A lawyer decides whether to accept lower-confidence sources.
>
> **Source attribution.** Where the memo cites a statute, regulation, or case, tag the citation: `[Westlaw]`, `[statute / regulator site]`, or the MCP tool name for citations retrieved from a legal research connector; `[web search — verify]` for web-search citations; `[model knowledge — verify]` for citations recalled from training data; `[user provided]` for citations from the counterparty draft or house files. Citations tagged `verify` carry higher fabrication risk and should be checked first. Never strip or collapse the tags.

```markdown
[WORK-PRODUCT HEADER — per plugin config ## Outputs]

# Vendor Agreement Review: [Counterparty] [Agreement Type]

**Reviewed:** [date]
**Contract value:** $[amount] / [term]
**Our role:** Customer

---

## Bottom line

[Two sentences. Can we sign this? What has to change first?]

**Issues (legal risk):** [N]🔴 [N]🟠 [N]🟡 [N]🟢
**Issues (business friction):** [N]🔴 [N]🟠 [N]🟡 [N]🟢

**Approval needed from:** [name]

---

## Deal-breaker check

[✅ Clear | ⛔ Present — see above]

---

## Issues by severity

[All the deviation blocks from Step 3, grouped Critical → Low]

---

## Favorable terms

[list]

## Missing provisions

[list]

---

## Approval routing

[from Step 5]

---

## Redline package

[If requested: consolidated markup-ready language for all proposed changes]
```
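
The two issue-count lines and the Critical → Low ordering can be derived from the Step 3 findings. A minimal sketch, assuming each finding is a dict with `legal` and `friction` ratings and that the memo sorts by legal risk; the field names, function names, and sample findings are hypothetical.

```python
from collections import Counter

ORDER = ["🔴", "🟠", "🟡", "🟢"]  # most to least severe


def tally(findings: list[dict], key: str) -> str:
    """Hypothetical helper: build a count line, including zero counts."""
    counts = Counter(finding[key] for finding in findings)
    return " ".join(f"{counts[level]}{level}" for level in ORDER)


def by_severity(findings: list[dict]) -> list[dict]:
    """Hypothetical helper: order findings Critical to Low (assumed: by legal risk)."""
    return sorted(findings, key=lambda finding: ORDER.index(finding["legal"]))


# Hypothetical findings.
findings = [
    {"section": "12.1", "legal": "🟢", "friction": "🟡"},
    {"section": "8.2", "legal": "🔴", "friction": "🟠"},
    {"section": "5.4", "legal": "🟠", "friction": "🟠"},
]
legal_line = tally(findings, "legal")  # "1🔴 1🟠 0🟡 1🟢"
friction_line = tally(findings, "friction")  # "0🔴 2🟠 1🟡 0🟢"
```

Computing both lines from the same list keeps the bottom-line counts from drifting out of step with the findings.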

## Integration: [CLM]

If a [CLM] MCP is connected, after the review:

- Check whether this counterparty already has agreements with us (this may inform negotiating posture: "we already gave them a 24-month cap on the last deal")
- Pull the workflow template that matches this agreement type
- Offer to create the [CLM] record with the review memo attached and approvers pre-routed

## Integration: DocuSign

If a DocuSign MCP is connected and the agreement is ready to sign (all greens or all issues accepted), offer to:
- Generate the envelope
- Route to signers in the right order per the escalation matrix

Do **not** send anything for signature without explicit instruction. "Ready to sign" is the lawyer's call, not yours.

**Before generating a signature envelope or routing for countersignature:** Read `## Who's using this` in `~/.claude/plugins/config/claude-for-legal/commercial-legal/CLAUDE.md`. If the Role is Non-lawyer, say:

> This step has legal consequences (signing binds the company to the whole agreement). Have you reviewed this with an attorney? If yes, proceed. If no, here's a brief to bring to them:
>
> [Generate a 1-page summary: counterparty, contract value, the issues found and how they were resolved, any risk the lawyer accepted, and what to ask the attorney before the envelope goes out.]
>
> If you need to find an attorney, solicitor, barrister, or other authorised legal professional: contact your professional regulator (state bar in the US, SRA/Bar Standards Board in England & Wales, Law Society in Scotland/NI/Ireland/Canada/Australia, or your jurisdiction's equivalent) for a referral service.

Do not proceed past this gate without an explicit yes.
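
The signature gates stack in order, which a short sketch can make explicit. It makes no DocuSign calls; the issue fields, the function name, and the returned action labels are hypothetical.

```python
def signature_action(
    issues: list[dict], role: str, attorney_answer: str, instructed_to_send: bool
) -> str:
    """Hypothetical helper: return the furthest step currently allowed."""
    # Gate 1: every issue is green or has been accepted.
    if not all(issue["risk"] == "Low" or issue["accepted"] for issue in issues):
        return "not ready"
    # Gate 2: a non-lawyer needs an explicit yes on attorney review.
    if role.startswith("Non-lawyer") and attorney_answer.strip().lower() != "yes":
        return "produce attorney brief"
    # Gate 3: nothing goes out without an explicit instruction.
    if not instructed_to_send:
        return "offer envelope"
    return "send"
```

Matching on a literal "yes" means a hedge such as "probably" keeps the gate closed.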

## Output formats

**Full memo (default):** As above. Goes in the [CLM] record or the Drive folder from `~/.claude/plugins/config/claude-for-legal/commercial-legal/CLAUDE.md` house-style section.

**Slack-sized summary:** Two lines and a link. For when someone asks "is this okay?" in a channel.

```
[Counterparty] [type] — NEEDS WORK. 1🔴 (uncapped liability §8.2), 2🟠. Full review: [link]. Needs [GC] approval.
```
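
A sketch of building that line from the findings, assuming only 🔴 and 🟠 issues are summarized and only the 🔴 ones are named. It covers only the NEEDS WORK case shown above; the field names and the function name are hypothetical.

```python
def slack_summary(counterparty: str, kind: str, findings: list[dict], link: str, approver: str) -> str:
    """Hypothetical helper: Slack-sized summary in the channel format."""
    red = [f for f in findings if f["legal"] == "🔴"]
    orange = [f for f in findings if f["legal"] == "🟠"]
    parts = []
    if red:
        named = "; ".join(f"{f['issue']} §{f['section']}" for f in red)
        parts.append(f"{len(red)}🔴 ({named})")
    if orange:
        parts.append(f"{len(orange)}🟠")
    if not parts:
        raise ValueError("no red or orange issues to summarize")
    verdict = f"NEEDS WORK. {', '.join(parts)}."
    return (
        f"{counterparty} {kind} \u2014 {verdict} "
        f"Full review: {link}. Needs {approver} approval."
    )
```

Run the destination check before posting, since a channel may sit outside the privilege circle.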

**Redline doc:** If the user asks for it, output a .docx with tracked changes. Use the docx skill. Comments on each change cite the playbook position.

## Quality checks before delivering

- [ ] `~/.claude/plugins/config/claude-for-legal/commercial-legal/CLAUDE.md` was loaded and quoted — not generic market positions
- [ ] Deal-breaker checked first
- [ ] Every issue has specific replacement language
- [ ] Risk levels are calibrated (not everything is Critical)
- [ ] Approver is named, not "escalate to legal"
- [ ] Counterparty context considered (BigCo vs. startup — affects what's worth fighting over)
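
Four of these checks are mechanical enough to lint; the deal-breaker order and counterparty context still need judgment. A rough sketch, assuming the memo is held as a dict; the field names, the list of vague approvers, and the function name are hypothetical.

```python
# Assumed list of approver values that do not name anyone.
VAGUE_APPROVERS = {"", "legal", "escalate to legal"}


def lint_memo(memo: dict) -> list[str]:
    """Hypothetical helper: return the checklist items the memo fails."""
    problems = []
    findings = memo["findings"]
    for finding in findings:
        if not finding.get("playbook_quote"):
            problems.append(f"§{finding['section']}: no playbook quote")
        if not finding.get("redline"):
            problems.append(f"§{finding['section']}: no replacement language")
    # Several findings that are all Critical suggests uncalibrated severity.
    if len(findings) > 1 and all(f["severity"] == "Critical" for f in findings):
        problems.append("every finding is Critical")
    if memo.get("approver", "").strip().lower() in VAGUE_APPROVERS:
        problems.append("approver is not named")
    return problems
```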

## Close with the next-steps decision tree

End with the next-steps decision tree per CLAUDE.md `## Outputs`. Customize the options to what this skill just produced — the five default branches (draft the X, escalate, get more facts, watch and wait, something else) are a starting point, not a lock-in. The tree is the output; the lawyer picks.

